---
name: chronology
description: Build or update a chronology from declared document sources and uploads — dated events extracted, de-duped, and tagged by significance per the matter theory. Use when the user asks to build a chronology or timeline from a production or matter file, says "chron from the production" or "what happened when", or needs a working, statement-of-facts, or witness-specific timeline.
argument-hint: "[slug] [--format=working|sof|witness-[name]]"
---

# /chronology

1. Load `~/.claude/plugins/config/claude-for-legal/litigation-legal/matters/[slug]/matter.md` → theory, pivot fact, key facts.
2. Load `~/.claude/plugins/config/claude-for-legal/litigation-legal/CLAUDE.md` → Document storage sources, default matter folder pattern.
3. Follow the workflow and reference below.
4. Identify sources in order: user-provided paths this session, default matter folder, declared sources from `~/.claude/plugins/config/claude-for-legal/litigation-legal/CLAUDE.md`.
5. For readable sources: extract dated events. For unreachable sources: note in Gaps.
6. De-dupe: merge duplicate events into one entry that lists all of its sources.
7. Tag significance (🔴/🟡/⚪) per matter theory.
8. Write `~/.claude/plugins/config/claude-for-legal/litigation-legal/matters/[slug]/chronology.md` (or format variant per flag).
9. If a prior version exists: increment the version number and present a diff summary to the user.
10. Confirm before finalizing: "Here's what I built. Scan the 🔴 entries — anything I miscalled?"

---

# Chronology

## Disclosed-document use restrictions

Before working with a set of litigation documents, ask: "Were any of these documents obtained through disclosure or discovery in legal proceedings?" If yes:

- **England & Wales (CPR 31.22):** Documents obtained through disclosure are subject to the implied undertaking — you may only use them for the purpose of the proceedings in which they were disclosed, unless the court grants permission, the disclosing party consents, or the document has been read in open court. Using them for a different matter, a different claim, or a commercial purpose without permission is a contempt.
- **US:** Protective orders and Rule 26(c) may impose similar restrictions. Check the order.
- **Other jurisdictions:** Similar restrictions commonly apply. Check the local rule.

Confirm: "This use is within the proceedings in which the documents were disclosed, or I have permission / consent, or the documents are now public." If not confirmed, flag it: "⚠️ Disclosed documents may have use restrictions. Confirm this use is permitted before proceeding."

## Purpose

Facts happen in order. The chronology is the spine every narrative hangs on: the statement of facts in a brief, reserve memos, settlement memos, depo prep, witness prep. Building a chron by hand is slow; AI is good at structured extraction. The catch is garbage in, garbage out: the chronology is only as reliable as the documents behind it. This skill pulls from the sources the configuration declares and from whatever the user uploads.

## Modes

This skill serves two practice settings. Pick a default from the user's `## Role` in the plugin's configuration CLAUDE.md; the user can override per-run with a flag.

- **`--matter` mode (default for in-house litigation counsel).** Matter-history-focused. Reads the matter's case theory and key facts from `matter.md`, pulls from declared document-storage sources (Google Drive, SharePoint, Gmail, iManage, CLM — whatever the `## Landscape` section of CLAUDE.md declares), and treats `history.md` as the running internal log (decisions, holds, reserve memos — intentionally not in the chronology). Output is matter-centric: what happened across the dispute, tagged for advocacy use.
- **`--documents` mode (default for firm associate / paralegal).** Production-document-focused. Reads the case theory from the configuration, then extracts from an eDiscovery export, a custodial file set, or a Bates-numbered production. Output is production-centric: what the documents show, with Bates citations, tagged per the case theory.

Both modes converge on the same output structure (timeline, 🔴/🟡/⚪ significance tags, gaps, SoF variant). The difference is the source profile and the significance frame.

If `## Role` is `solo` or `other`, default to `--matter` but mention both modes on the first run and let the user pick.
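
The mode rules above reduce to a small precedence order: explicit flag, then role default, then ask. A minimal sketch, using a hypothetical `pick_mode` helper and the plugin's role strings (`in-house`, `firm-associate`, `solo`, `other`).

```python
from typing import Sequence, Tuple

# Role values come from `## Role` in CLAUDE.md.
ROLE_DEFAULTS = {
    "in-house": "matter",
    "firm-associate": "documents",
}


def pick_mode(role: str, flags: Sequence[str], first_run: bool) -> Tuple[str, bool]:
    """Hypothetical helper. Return (mode, offer_both_modes_to_user)."""
    if "--matter" in flags and "--documents" in flags:
        raise ValueError("pass only one of --matter / --documents")
    # A per-run flag always overrides the role default.
    if "--matter" in flags:
        return "matter", False
    if "--documents" in flags:
        return "documents", False
    if role in ROLE_DEFAULTS:
        return ROLE_DEFAULTS[role], False
    # solo or other: default to matter,
    # and surface both modes on the first run only.
    return "matter", first_run
```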

## Side framing (significance tags)

The same event is significant in different ways depending on whether the practitioner is proving a claim or disproving it. Read `## Side` in the practice profile (and the per-matter posture if the matter overrides the default):

- **Plaintiff (offensive framing)** — 🔴 marks events that *establish* elements of the claim (liability, causation, damages, notice), *close* gaps the defense will try to open, or *start* statute-of-limitations clocks in the plaintiff's favor. 🟡 marks events that support the claim but are subject to impeachment. ⚪ is background context.
- **Defense (defensive framing)** — 🔴 marks events that *break* elements of the claim (failure of causation, notice, reliance), *open* statute-of-limitations or jurisdictional defenses, or *support* affirmative defenses (release, waiver, assumption of risk, comparative fault). 🟡 marks events that undermine the plaintiff's narrative. ⚪ is background.
- **Both / varies** — ask the user per-chronology which side's framing to apply for significance tags. The underlying timeline is side-neutral; only the significance read changes.

Note the applied framing at the top of the output: `Significance tags applied from [plaintiff / defense] perspective.` When producing a Statement of Facts variant, use the side default unless the user specifies otherwise.
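
One way to resolve which framing applies and produce that header line. This is a sketch only: `framing_line`, its parameters, and the lowercase side strings are assumptions.

```python
from typing import Optional

SIDES = ("plaintiff", "defense")  # assumed normalized values of `## Side`


def framing_line(profile_side: str,
                 matter_side: Optional[str] = None,
                 user_pick: Optional[str] = None) -> Optional[str]:
    """Hypothetical helper. Return the header line, or None if the user must be asked."""
    # The per-matter posture, when set, overrides the practice profile.
    side = matter_side or profile_side
    if side not in SIDES:
        # "Both / varies": the user picks a side for this chronology.
        if user_pick not in SIDES:
            return None
        side = user_pick
    return f"Significance tags applied from {side} perspective."
```

Returning `None` instead of guessing keeps the "ask the user" step from being skipped.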

## Load context

Common:
- Plugin configuration CLAUDE.md → case theory context (in-house: `## Landscape` for document sources; firm associate: `## Case theory` and `## Document review` for platform + custodians), `## Outputs` for the work-product header, `## Decision posture` for the privilege-flagging rule.
- Prior `chronology.md` for this matter, if it exists.
- Any files the user uploads or paths they provide in-session.

`--matter` mode also reads:
- `~/.claude/plugins/config/claude-for-legal/litigation-legal/matters/[slug]/matter.md` → case theory, key facts, pivot fact (for significance tagging), key dates.
- Default matter folder pattern from CLAUDE.md → where docs for this slug live.

`--documents` mode also reads:
- eDiscovery platform metadata if a connector is available (Everlaw, Relativity, DISCO, Aurora) — by custodian + date range.
- Bates-range manifest or production index if the user points at one.

**Conflicts gate — unbypassable (`--matter` mode).** Before building the chronology, check `~/.claude/plugins/config/claude-for-legal/litigation-legal/matters/_log.yaml` for the matter slug. If the matter is not in `_log.yaml`, refuse and route:

> "I don't see [matter slug] in the matter log. Run `/litigation-legal:matter-intake` first so the conflicts check runs and the matter workspace is set up. I won't build a chronology on a matter that hasn't been intaken — the conflicts check is the gate."

Do not proceed on a matter that has not been through intake. Intake is what runs conflicts and writes the `_log.yaml` row this skill reads from. `--documents` mode (running against an ad-hoc document set without a matter slug) is exempt from the gate, but treat its outputs as pre-matter research and do not file them as matter work product.
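
A minimal sketch of the gate, taking the matter slugs found in `_log.yaml` as input (the log's schema is not defined here). The names `conflicts_gate` and `NotIntaken` are hypothetical.

```python
from typing import Iterable, Optional


class NotIntaken(Exception):
    """Hypothetical: raised when the matter is missing from the log."""


def conflicts_gate(mode: str, slug: Optional[str],
                   logged_slugs: Iterable[str]) -> str:
    """Return how the output should be treated, or raise to stop the run."""
    # Documents mode (ad-hoc document set without a matter slug) is exempt.
    if mode == "documents":
        return "pre-matter research"
    if slug is None or slug not in set(logged_slugs):
        raise NotIntaken(
            f"I don't see {slug} in the matter log. "
            "Run /litigation-legal:matter-intake first."
        )
    return "matter work product"
```

Raising rather than returning a warning means no later step can run on a matter that skipped intake.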

## Workflow

### Step 0: Privilege gate (runs first, every time)

Chronology work pulls from documents, and documents are often privileged (attorney-client, work product, common interest, joint defense). In-house matter files are frequently privileged by default; eDiscovery productions, especially rolling or common-interest productions, often contain privileged or unreviewed material. Extracting content from a privileged document into a chronology that later gets shared can *risk* waiver, depending on who receives it and under what doctrine (common-interest, joint-defense, Kovel, and work-product protections may apply). Waiver analysis is fact-specific: get counsel sign-off before distributing.

The skill will not extract until the user picks a privilege posture:

> Before I extract: how have the sources been privilege-screened?
>
> - **A. All sources cleared** — you've already screened these. I extract without privilege flags. Output is discovery-ready posture; still marked work product.
>
> - **B. Mixed or not yet screened** — I extract and tag every entry with a `priv` flag: `ok` (sourced from clearly non-privileged material), `flag` (sourced from potentially privileged material — A/C, WP, common interest), or `review` (source unclear). Flagged entries are visually marked in the output, and the Statement-of-Facts variant filters them out by default.
>
> - **C. Abort — screen first** — pause the skill. Screen the sources. Return and re-run.

Record the choice in the chronology header as `privilege_posture: A-cleared | B-mixed | C-aborted`. If B or C, record the rationale briefly.

**Why a gate and not just a warning:** a warning gets read once and forgotten. A gate forces the posture decision into the record, which means every chronology file carries its own provenance — anyone reading it later knows whether entries were derived from privilege-screened material.
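
The gate can be sketched as a function that refuses to return until it has a valid choice. `record_posture` is a hypothetical helper; the three posture values come from the step above.

```python
from typing import List, Optional, Tuple

POSTURES = {"A": "A-cleared", "B": "B-mixed", "C": "C-aborted"}


def record_posture(choice: Optional[str],
                   rationale: str = "") -> Tuple[List[str], bool]:
    """Hypothetical helper. Return (header_lines, may_extract)."""
    if choice not in POSTURES:
        # No default posture: extraction cannot start without an answer.
        raise ValueError("privilege posture must be A, B, or C")
    header = [f"privilege_posture: {POSTURES[choice]}"]
    if choice in ("B", "C"):
        if not rationale.strip():
            raise ValueError("postures B and C need a brief rationale")
        # Record the brief rationale.
        header.append(rationale.strip())
    # C records the decision but blocks extraction.
    return header, choice != "C"
```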

### Step 1: Identify document sources

**`--matter` mode:**

1. **User-provided paths** — anything dropped in this session (file paths, drive links, email exports).
2. **Default matter folder** — from CLAUDE.md's document-storage pattern, expanded for this slug (e.g., `G:/Legal/Matters/acme-v-us-2026`).
3. **Declared sources** — the `Document storage` table in CLAUDE.md, filtered to ones this matter might touch (e.g., Gmail archive for sender-side communications, SharePoint legal folder).
4. **Ask** — if sources look thin, prompt: "I can build from what I have, but the chronology will be incomplete. Anything else to point me at? Key emails, contracts, internal memos, production letters?"

**`--documents` mode:**

1. **Production export / Bates set** — the user points at the production directory or a manifest; the skill reads by Bates range + date.
2. **eDiscovery connector** — if an MCP connector is available (Everlaw, Relativity, DISCO, Aurora), pull by custodian + date range.
3. **Custodial files** — if the user provides raw custodial mailboxes or drive exports, read those too.
4. **Ask** — if coverage looks thin for a key custodian or date range, prompt.

### Step 2: Pull + read

For each source with readable files:

- **PDFs, emails (.eml), .docx, .txt** — read directly.
- **Email archives (Gmail, Outlook)** — if an MCP connector is authenticated, query by date range + counterparty / key terms; otherwise the user exports relevant threads to a folder.
- **eDiscovery platforms (Everlaw, Relativity, DISCO, Aurora)** — if connector is available, pull by custodian + date range; otherwise the user provides an export.

If the skill can't access a declared source, name it explicitly in the output's Gaps section rather than silently proceeding.
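
For file-based sources in `--matter` mode, Steps 1 and 2 amount to walking the sources in priority order and recording every miss. A minimal sketch that assumes local paths only (connectors are out of scope); `plan_sources` and the gap wording are hypothetical.

```python
from pathlib import Path
from typing import List, Sequence, Tuple

READABLE = {".pdf", ".eml", ".docx", ".txt"}  # formats read directly in Step 2


def plan_sources(user_paths: Sequence[str], matter_folder: str,
                 declared: Sequence[str]) -> Tuple[List[Path], List[str]]:
    """Hypothetical helper. Return (files_to_read, gap_notes)."""
    files: List[Path] = []
    gaps: List[str] = []
    # Priority order: session paths, default matter folder, declared sources.
    for source in [*user_paths, matter_folder, *declared]:
        path = Path(source)
        if path.is_dir():
            candidates = sorted(p for p in path.rglob("*") if p.is_file())
        elif path.is_file():
            candidates = [path]
        else:
            gaps.append(f"{source}: not accessible this run")
            continue
        for item in candidates:
            if item.suffix.lower() not in READABLE:
                gaps.append(f"{item}: format not read directly; export needed")
            elif item not in files:  # the same path can arrive via two sources
                files.append(item)
    return files, gaps
```

Every source ends up in one of the two lists, so nothing drops out silently.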

**No silent supplement.** If source coverage for an era of the matter is thin — fewer documents than expected for a claimed time window, a custodian whose mailbox isn't accessible, a production that hasn't landed — report what was found and stop. Do NOT fill gaps from web search, public record search, or model knowledge about the matter without asking. Say: "Sources returned [N] events for [period / custodian]. Coverage appears thin. Options: (1) point me at additional sources (Bates, folder, mailbox), (2) try a different MCP connector if configured, (3) search the web for public-record events in this window — results will be tagged `[web search — verify]` and should be checked against a primary source before relying, or (4) stop here and note the gap. Which would you like?" A lawyer decides whether to accept lower-confidence sources; the skill does not decide for them.

**Source attribution.** Tag every chronology entry with where the event came from: the file path, Bates number, MCP connector, or declared document-storage source for events extracted from retrieved documents (already captured in the Sources column). For any event or date that cannot be traced to a retrieved document — e.g., a fact recalled from model training data, a public-record event found via web search — tag it inline: `[web search — verify]`, `[model knowledge — verify]`, or `[user provided]` where the user stated the fact in-session. Entries tagged `verify` carry higher fabrication risk than document-sourced entries and should be checked first. Never strip or collapse the tags — they are counsel's fastest signal about which entries to verify before pulling them into a brief or SoF.

**Tagging reaches every section that states a legal conclusion, deadline, or computed date — not just timeline entries.** The timeline is sourced from documents. The Gaps section, the Key events section, the Theory tie lines, and any statement of limitations, tolling event, filing deadline, discovery cutoff, or privilege determination are legal analysis the skill writes from model knowledge unless sourced. Every such statement carries a provenance tag: `[computed from: <rule cited with tag>]`, `[model knowledge — verify]`, `[user provided]`, or a research-connector tag if retrieved in this session. A statute-of-limitations window with no tag defaults to `[model knowledge — verify]`. A "key event" line that characterizes a fact's legal significance is analysis and needs the tag. The rule is simple: if it's an assertion about the law, not an assertion about what a document says, it must carry the same provenance tag the timeline entries do. When no research connector is reachable and the skill is computing deadlines or citing rules, record it in the **Sources:** line of the reviewer note (see plugin CLAUDE.md `## Outputs`) — do not emit a standalone banner.
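
The default-tag and check-first rules are mechanical once a line has been identified as a statement about the law (that identification is judgment and is assumed done). A sketch with hypothetical helpers `ensure_tag` and `verify_first`; applying the limitations-window default to every untagged legal statement is an assumption.

```python
from typing import List, Sequence

DEFAULT_TAG = "[model knowledge \u2014 verify]"
KNOWN_TAGS = (
    DEFAULT_TAG,
    "[web search \u2014 verify]",
    "[user provided]",
    "[computed from:",  # prefix only: the cited rule nests its own tag
)


def ensure_tag(statement: str, connector_tags: Sequence[str] = ()) -> str:
    """Append the default tag to an untagged legal statement; never strip one."""
    if any(tag in statement for tag in (*KNOWN_TAGS, *connector_tags)):
        return statement
    # Assumption: untagged legal analysis is treated as model knowledge.
    return f"{statement} {DEFAULT_TAG}"


def verify_first(statements: Sequence[str]) -> List[str]:
    """Move `verify`-tagged lines to the front, keeping order within each group."""
    return sorted(statements, key=lambda s: "verify]" not in s)
```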

### Step 3: Extract events

For each document, identify dated events:

- **Email:** `[date] [sender] told [recipient] [subject/content]`
- **Meeting:** `[date] [attendees] met about [topic]` (per calendar entry or notes)
- **Decision:** `[date] [decision-maker] decided [what]` (per memorializing doc)
- **Filing / pleading:** `[date] [party] filed [motion/complaint/response]`
- **External event:** `[date] [thing happened]` (contract signed, product launched, regulator acted, event crossed a threshold)

Most documents yield one event. Some yield none (undated, or no event established); some yield several (a meeting summary covering several decisions).
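
The email pattern is the easiest to illustrate because the date and parties sit in headers. A minimal sketch using Python's standard `email` package; `email_event`, its field names, and the sample message are hypothetical, and the subject line stands in for a reading of the body.

```python
from email import message_from_string, policy
from email.utils import parsedate_to_datetime
from typing import Optional


def email_event(raw: str, source: str) -> Optional[dict]:
    """Hypothetical helper. Return one event, or None for an undated email."""
    msg = message_from_string(raw, policy=policy.default)
    try:
        header = msg["Date"]
        if header is None:
            return None
        when = parsedate_to_datetime(str(header))
    except (TypeError, ValueError):
        return None  # unparseable date: zero events, never a guessed one
    return {
        # Assumption: keep the calendar date in the header's own UTC offset.
        "date": when.date().isoformat(),
        "event": f'{msg["From"]} told {msg["To"]}: {msg["Subject"]}',
        "sources": [source],
    }


# Hypothetical message, for illustration only.
SAMPLE = (
    "From: a@example.com\nTo: b@example.com\nSubject: Notice of breach\n"
    "Date: Fri, 14 Mar 2025 09:30:00 -0400\n\nbody\n"
)
event = email_event(SAMPLE, "notice.eml")
```

A late-night email can fall on different dates in different time zones, so the offset choice is worth stating when the date matters to the theory.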

**Privilege flag per entry (only when privilege_posture == B-mixed). Three-state rule — never silently decide a subjective privilege test isn't met:**

- `priv: ok` means the source is **confidently** non-privileged (filings, regulatory correspondence, public docs, counterparty communications without our counsel). Use it only when there's no plausible privilege theory.
- `priv: flag` means the source is confidently or likely privileged (communications with counsel, work-product memos, privileged drafts, joint-defense material). **Default for anything uncertain:** if the dominant-purpose call is close, litigation contemplation is borderline, or the content is mixed, it goes here, not in `ok`.
- `priv: review` means the source is unclear on its face and the skill could not make the call at all (no sender/recipient metadata, unreadable, etc.).

When `priv: flag` or `priv: review`, add `[SME VERIFY: privilege status]` inline so the counsel sees it during review. Under-flagging waives privilege (one-way door); over-flagging is corrected by counsel in review (two-way door). Prefer the recoverable error.
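
The three-state rule can be sketched as a decision order in which `ok` has exactly one way in. The inputs are assumptions: `plausible_theory` stands for the first-pass read (`True`, `False`, or `None` for a close call), and `priv_flag` is a hypothetical name.

```python
from typing import Optional, Tuple

SME_NOTE = "[SME VERIFY: privilege status]"


def priv_flag(readable: bool, has_metadata: bool,
              plausible_theory: Optional[bool]) -> Tuple[str, str]:
    """Hypothetical helper. Return (priv value, inline note)."""
    if not readable:
        return "review", SME_NOTE
    # `is False` matters: None (uncertain) must not fall through to ok.
    if plausible_theory is False:
        return "ok", ""
    if plausible_theory is None and not has_metadata:
        return "review", SME_NOTE  # nothing to base a call on
    # Likely privileged, or a close call: take the recoverable error.
    return "flag", SME_NOTE
```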

### Step 4: De-dupe

The same event surfaces in multiple documents: a meeting is on three calendars and produces a summary email — that's **one event with four sources**, not four events. Merge. The merged entry cites all sources.
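
A minimal sketch of the merge, assuming each raw event already has a normalized `key` naming the underlying occurrence (deciding that two documents describe the same event is the judgment step). The field names are hypothetical.

```python
from typing import Dict, List, Tuple


def dedupe(events: List[dict]) -> List[dict]:
    """Merge events sharing (date, key); union sources in first-seen order."""
    merged: Dict[Tuple[str, str], dict] = {}
    for ev in events:
        ident = (ev["date"], ev["key"])
        if ident not in merged:
            merged[ident] = {**ev, "sources": list(ev["sources"])}
            continue
        entry = merged[ident]
        entry["sources"] += [s for s in ev["sources"] if s not in entry["sources"]]
    # ISO dates sort chronologically as strings.
    return sorted(merged.values(), key=lambda e: e["date"])


# Hypothetical: three calendars plus a summary email for one meeting.
raw = [{"date": "2025-01-10", "key": "pricing-meeting", "sources": [s]}
       for s in ["cal-1", "cal-2", "cal-3", "summary.eml"]]
timeline = dedupe(raw)
```

Because the date is part of the identity, two documents that date the same event differently stay as two entries.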

### Step 5: Tag significance — per case theory

Read the pivot fact and key facts from `matter.md` (`--matter` mode) or from the configuration's `## Case theory` section (`--documents` mode). Tag each event:

- 🔴 **Key** — event is part of the pivot fact or a key fact for/against us
- 🟡 **Relevant** — context, pattern evidence, supports a secondary argument
- ⚪ **Background** — useful for completeness, not going in the brief

**Discipline:** a chronology of 300 entries with 300 🔴 tags has no tags. Reserve 🔴 for events that would genuinely move a factfinder. If in doubt, 🟡.

**Borderline tagging:** when an entry sits between 🔴 and 🟡 (or 🟡 and ⚪), tag at the lower significance and add `[SME VERIFY — borderline significance call]` inline. Counsel's judgment will override the skill's call. A chronology that confidently over-tags is less useful than one that surfaces its uncertainty.
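
The round-down rule, sketched under the assumption that the read against the case theory yields a set of plausible tags per event. `settle_tag` is a hypothetical name; the marker uses the colon form listed under Marker discipline.

```python
from typing import Iterable, Tuple

ORDER = ["⚪", "🟡", "🔴"]  # lowest to highest significance
BORDERLINE = "[SME VERIFY: borderline significance call]"


def settle_tag(plausible: Iterable[str]) -> Tuple[str, str]:
    """Hypothetical helper. Return (tag, inline note) for one event."""
    options = set(plausible)
    if not options:
        raise ValueError("need at least one plausible tag")
    # Always take the lowest option; more than one option means borderline.
    tag = min(options, key=ORDER.index)
    return tag, BORDERLINE if len(options) > 1 else ""
```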

### Step 6: Write

Default output is the working chronology. Variants on request.

## Output formats

### Working chronology (default)

Location: `~/.claude/plugins/config/claude-for-legal/litigation-legal/matters/[slug]/chronology.md`. Complete, tagged, annotated. The reference doc counsel works from.

```markdown
[WORK-PRODUCT HEADER — per plugin config ## Outputs — differs by role; see `## Who's using this`]

> **Privilege inheritance.** This chronology is derived from matter documents that may be attorney-client-privileged, work-product-protected, common-interest / joint-defense material, or a mix. It inherits the sources' protection status. Distributing it beyond the privilege circle — to business stakeholders outside the engagement, to opposing counsel, to a regulator — can waive protection over both the chronology and the underlying sources. Store with privileged matter material, mark consistently with house privilege conventions, and make distribution decisions deliberately. The privilege-posture choice captured below is the provenance stamp for any later distribution call.

# Chronology — [Matter Name]

> Significance tags (🔴/🟡/⚪) and privilege flags (🔒) are first-pass reads requiring `[SME VERIFY]` before use in any external work product (briefs, SoF, board memo, outside counsel deliverable).

**Matter:** [slug]
**Mode:** matter | documents
**Built:** [YYYY-MM-DD]
**Sources:** [N] documents across [source types]
**Entries:** [N] ([N] 🔴 / [N] 🟡 / [N] ⚪)
**Pivot fact:** [one sentence]
**Privilege posture:** A-cleared | B-mixed | C-aborted
**Flagged entries:** [N] 🔒 *(only present when posture == B-mixed)*

---

## Timeline

| Date | Event | Tag | 🔒 | Sources |
|---|---|---|---|---|
| [YYYY-MM-DD] | [what happened, one sentence] | 🔴/🟡/⚪ | [blank / 🔒-flag / 🔒-review] | [file paths or Bates] |

---

## Key events (🔴 only)

[Pulled out, each with a line on why it matters to the theory.]

### [date] — [event title]
- What: [one line]
- Theory tie: [why this matters]
- Sources: [list]

---

## Gaps

**Date ranges with no events:**
[ranges — where are documents for this period?]

**Expected but missing:**
[events we'd expect to see documented but don't — e.g., "contract amendments between 2024-06 and 2025-03 — not produced"]

**Unreadable sources:**
[sources declared in CLAUDE.md but not accessible this run — e.g., "Everlaw production — no MCP connector; export needed"]

---

## Marker discipline

- `[VERIFY: factual assertion — date, attendees, content]` — not yet confirmed against the underlying doc
- `[UNCERTAIN: legal characterization — e.g., whether an event establishes a regulatory trigger]`
- `[CITE NEEDED: Bates / exhibit / depo page:line]`
- `[SME VERIFY: privilege status | borderline significance call]` — counsel judgment needed

---

## Version
- v[N] built on [date] from [source summary]
- v[N-1] built on [date] (prior, superseded)
```
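
Three parts of the template can be computed from the entry list: the timeline rows, the **Entries** count, and candidate date ranges for Gaps. A sketch only; the helper names, field names, sample entry, and the 60-day threshold are assumptions.

```python
from collections import Counter
from datetime import date
from typing import List, Tuple

LOCK = {"flag": "🔒-flag", "review": "🔒-review"}  # ok or unset renders blank


def timeline_row(e: dict) -> str:
    event = e["event"].replace("|", "\\|")  # a raw pipe would split the cell
    lock = LOCK.get(e.get("priv"), "")
    sources = "; ".join(e["sources"])
    return f"| {e['date'].isoformat()} | {event} | {e['tag']} | {lock} | {sources} |"


def entries_line(entries: List[dict]) -> str:
    n = Counter(e["tag"] for e in entries)
    return f"**Entries:** {len(entries)} ({n['🔴']} 🔴 / {n['🟡']} 🟡 / {n['⚪']} ⚪)"


def empty_ranges(entries: List[dict], min_days: int = 60) -> List[Tuple[date, date]]:
    """Consecutive event dates more than min_days apart (assumed threshold)."""
    days = sorted({e["date"] for e in entries})
    return [(a, b) for a, b in zip(days, days[1:]) if (b - a).days > min_days]


# Hypothetical entry, for illustration only.
sample = {"date": date(2025, 3, 14), "event": "Breach notice sent", "tag": "🟡",
          "priv": "flag", "sources": ["notice.eml"]}
row = timeline_row(sample)
```

The right threshold depends on how dense the matter's record is, so treat the ranges as prompts for counsel rather than findings.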

### Statement-of-facts chronology (on request)

Filter to 🔴 and relevant 🟡 only. Present as prose in chronological narrative order — the skeleton for a brief's fact section. Each paragraph is one event or tightly linked cluster, with record citations.

**Privilege filter default:** when `privilege_posture == B-mixed`, 🔒-flag and 🔒-review entries are **excluded** by default. The SoF variant is intended for eventual external use (briefs, disclosures, negotiations with the counterparty), so 🔒 entries don't belong there until counsel confirms privilege status. If the user wants 🔒 entries included anyway, require an explicit `--include-flagged` acknowledgment and capture it in the output header as a permanent record.
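
The selection step for the SoF variant, as a minimal sketch. `sof_entries`, the `sof_relevant` field (standing in for the judgment that a 🟡 entry belongs in the brief), and the header wording are assumptions.

```python
from typing import List, Tuple


def sof_entries(entries: List[dict], posture: str,
                include_flagged: bool = False) -> Tuple[List[dict], List[str]]:
    """Hypothetical helper. Return (selected entries, extra header lines)."""
    # Every key event, plus only the relevant entries marked for the brief.
    picked = [e for e in entries
              if e["tag"] == "🔴" or (e["tag"] == "🟡" and e.get("sof_relevant"))]
    header: List[str] = []
    if posture == "B-mixed":
        if include_flagged:
            # Assumed wording for the recorded acknowledgment.
            header.append("User acknowledged --include-flagged: 🔒 entries included.")
        else:
            # Allow-list on ok, so an entry with no flag is excluded too.
            picked = [e for e in picked if e.get("priv") == "ok"]
    return sorted(picked, key=lambda e: e["date"]), header
```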

### Witness-specific chronology (on request)

Filter to events where a named witness is sender, recipient, attendee, or subject. Feeds witness prep and helps reconstruct what a witness knew when.
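
A sketch of that filter, assuming each entry stores its participants as lists under the four role names above. `witness_entries` and the alias list are hypothetical; aliases matter because one person may appear by name on a calendar and by address in an email.

```python
from typing import List, Sequence

ROLES = ("sender", "recipient", "attendee", "subject")  # assumed field names


def witness_entries(entries: List[dict], aliases: Sequence[str]) -> List[dict]:
    """Keep entries naming the witness, and record the role(s) they held."""
    wanted = {a.casefold() for a in aliases}
    hits = []
    for e in entries:
        # Exact, case-insensitive match avoids pulling in similar names.
        roles = [r for r in ROLES
                 if wanted & {name.casefold() for name in e.get(r, [])}]
        if roles:
            hits.append({**e, "witness_roles": roles})
    return sorted(hits, key=lambda e: e["date"])
```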

## Incremental builds

If `chronology.md` exists:

- Read the prior version
- Build the new chronology from current sources
- Diff: new events (since last build), modified entries (new sources added to existing events), removed entries (rare; note why)
- Keep the prior version's line under `## Version`, marked superseded; write the new version as `v[N+1]`
- Output a summary of what changed
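
The diff step can be sketched as set arithmetic, assuming each entry has a stable id across builds (the id scheme and `diff_builds` are hypothetical).

```python
from typing import Dict, List


def diff_builds(prior: Dict[str, List[str]], current: Dict[str, List[str]],
                prior_version: int) -> dict:
    """Compare two builds, each mapping an assumed stable event id to its sources."""
    modified = {}
    for event_id in sorted(prior.keys() & current.keys()):
        added = [s for s in current[event_id] if s not in prior[event_id]]
        if added:
            modified[event_id] = added
    return {
        "version": f"v{prior_version + 1}",
        "new": sorted(current.keys() - prior.keys()),
        "modified": modified,
        # The diff only lists removals; the reason for each is written separately.
        "removed": sorted(prior.keys() - current.keys()),
    }
```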

## Integration with matter.md / history.md

**Intentionally separate** (in-house `--matter` mode). `history.md` is counsel's running log — decisions, updates, procedural milestones, internal strategy notes. `chronology.md` is the advocacy-facing timeline of facts. They overlap but don't merge:

- A hold was issued → goes in history.md (internal action). Usually not in chronology (not a fact of the dispute).
- The counterparty sent a breach notice on March 14 → goes in chronology.md (🟡 — establishes their knowledge). Also in history.md if the intake referenced it.
- Our reserve recommendation memo was drafted → history.md only.

When counsel wants history events in the chronology, they can paste them. The default is they stay separate.

## What this skill does not do

- **Resolve contradictions.** When two documents say different things about when an event happened, both entries go in with a flag. Resolution is counsel's call; may require witness interview or further discovery.
- **Invent events not in the sources.** If it's not in the documents (and not in matter.md or the configuration as a captured fact), it's not in the chronology — but "Gaps" might call it out as missing.
- **Guarantee completeness.** A chronology is only as good as the sources. If the eDiscovery production is ongoing and only 20% has landed, the chronology reflects that. Name the limitation.
- **Decide privilege status for the user.** The Step 0 gate forces the posture choice; the per-entry `priv` flag captures first-pass classification. Actual privilege determinations are counsel's call per `[SME VERIFY]` flags.
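
The first limit above still requires the skill to notice a date conflict. A minimal sketch that flags both entries and picks neither, assuming a normalized `key` per underlying event; `flag_date_conflicts`, the `note` field, and the note wording are hypothetical.

```python
from collections import defaultdict
from typing import List


def flag_date_conflicts(entries: List[dict]) -> List[dict]:
    """Annotate entries whose event has more than one date; drop nothing."""
    dates = defaultdict(set)
    for e in entries:
        dates[e["key"]].add(e["date"])
    result = []
    for e in entries:
        others = sorted(dates[e["key"]] - {e["date"]})
        if others:
            # Assumed wording, using the VERIFY marker for factual assertions.
            e = {**e, "note": f"[VERIFY: date conflicts with {', '.join(others)}]"}
        result.append(e)
    return result
```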
