---
name: claim-chart
description: Build or review an element chart — a patent claim chart (infringement, invalidity, or review) or a civil element chart for any cause of action or defense — with every cell pin-cited and gap detection as the priority output. Use when the user asks for a claim chart, element chart, proof chart, infringement or invalidity contention, element-by-element mapping, or asks "what are we missing to prove [claim]".
argument-hint: '[--patent | --civil] [--infringement | --invalidity | --review] [--claim <n>] [--count <name>] [--target <slug>]'
---

# /claim-chart

1. Load `~/.claude/plugins/config/claude-for-legal/litigation-legal/CLAUDE.md` → role, work-product header, decision posture, document storage.
2. If matter workspaces enabled, confirm or select the active matter; load `matter.md` (side, jurisdiction, phase, theory, pleadings).
3. Follow the workflow and reference below.
4. Mode selection:
   - `--patent` → patent claim chart. Require patent number and at least one asserted claim. Sub-modes: `--infringement`, `--invalidity`, `--review`.
   - `--civil` → civil element chart. Require the cause of action (or defense) and the side.
   - No flag → ask the user which.
5. For civil mode: consult `references/element-templates.md` in the skill directory for the baseline element list. Confirm the controlling pattern instruction or statute with the user before mapping.
6. For patent mode: parse asserted claims into elements, flag disputed terms for construction, apply any Markman order.
7. Map elements against the target (accused product / prior art / evidence corpus / chart under review). Every cell pin-cited. Apply the apostrophe-prefix neutralization before writing any cell value starting with `=`, `+`, `-`, `@`, tab, or CR.
8. Produce the gap list (civil) or needs-evidence list (patent) — the priority output.
9. Write markdown, CSV (values + `_sources` companion), and Excel or Sheets per user preference. Work-product header on every output.
10. Write to the matter's `claim-charts/` folder if a matter is active; otherwise the practice-level `claim-charts/` folder. Append a one-line entry to `history.md` if a matter is active.
11. Return a summary readout: claim(s), target(s), jurisdiction, phase, element counts by state, the gap list, file paths, and the reminder that every cell is a lead.

---

# Claim Chart

## Disclosed-document use restrictions

Before working with a set of litigation documents, ask: "Were any of these documents obtained through disclosure or discovery in legal proceedings?" If yes:

- **England & Wales (CPR 31.22):** Documents obtained through disclosure are subject to the implied undertaking — you may only use them for the purpose of the proceedings in which they were disclosed, unless the court grants permission, the disclosing party consents, or the document has been read in open court. Using them for a different matter, a different claim, or a commercial purpose without permission is a contempt.
- **US:** Protective orders and Rule 26(c) may impose similar restrictions. Check the order.
- **Other jurisdictions:** Similar restrictions commonly apply. Check the local rule.

Confirm: "This use is within the proceedings in which the documents were disclosed, or I have permission / consent, or the documents are now public." If not confirmed, flag it: "⚠️ Disclosed documents may have use restrictions. Confirm this use is permitted before proceeding."

## A CHART IS A DRAFT, NOT A FINDING OR A CONTENTION

**Put this at the top of every output. Do not drop it. Do not soften it.**

> This chart is a draft for attorney analysis and verification, not a filed contention, an MSJ brief, an opening statement, or a legal opinion. Every mapping is a lead the attorney must verify against the source. The elements listed come from pattern jury instructions, the Restatement, or the claim language as parsed — the **controlling** authority in the user's jurisdiction (CACI / NYPJI / the circuit's pattern charge / the governing statute / a Markman order) may differ and always controls. Gap detection is a starting point for discovery or a motion; it is not a conclusion about the merits.

Under-flagging a gap is a one-way door — a complaint filed without plausibility on an element, an MSJ response served without evidence for a disputed element, or a case tried without proof of damages. Over-flagging is a two-way door — the attorney clears flags in review. The default is biased toward the two-way door.

---

## Matter context

Check `## Matter workspaces` in the practice-level CLAUDE.md. If `Enabled` is `✗` (the default for in-house users), skip the rest of this paragraph — skills use practice-level context and the matter machinery is invisible. If enabled and there is no active matter, ask: "Which matter is this for? Run `/litigation-legal:matter-workspace switch <slug>` or say `practice-level`." Load the active matter's `matter.md` — especially the case theory, the pleading / complaint (for the elements actually alleged), the jurisdiction, any Markman order or stipulated constructions (patent mode), and the phase of the case. Write outputs to the matter folder at `~/.claude/plugins/config/claude-for-legal/litigation-legal/matters/<matter-slug>/claim-charts/`. Never read another matter's files unless `Cross-matter context` is `on`.

---

## Load context

- `~/.claude/plugins/config/claude-for-legal/litigation-legal/CLAUDE.md` → role, work-product header, decision posture, document storage, case-theory scaffolding
- Active matter's `matter.md` — claims, defenses, side, jurisdiction, phase, theory
- For civil mode: the complaint or counterclaim (for the actually-pleaded counts), any answer (for the actually-pleaded affirmative defenses), the relevant pattern jury instruction source, and the governing statute if statutory. Also the evidence corpus — deposition transcripts, declarations, produced documents, expert reports.
- For patent mode: the patent, the asserted claims, the specification, prosecution history if available, the accused-product material or prior art reference, any Markman order or stipulated constructions.

If `CLAUDE.md` has `[PLACEHOLDER]` markers, surface this bounce:

> I notice you haven't configured your practice profile yet — that's how I tailor risk calibration, landscape, and house style to your practice.
>
> **Two choices:**
> - Run `/litigation-legal:cold-start-interview` (2 minutes) to configure your profile, then I'll run this tailored to YOUR practice.
> - Say **"provisional"** and I'll run this against generic defaults — US jurisdiction, middle risk appetite, lawyer role, no playbook — and tag every output `[PROVISIONAL — configure your profile for tailored output]` so you can see what I do before committing.

### Provisional mode

If the user says "provisional," build the claim chart normally using these generic defaults: middle risk appetite, lawyer role, US jurisdiction, no practice-level playbook (work from the matter's pleadings and the elements of the claims as pleaded). Tag the reviewer note and every row of the chart with `[PROVISIONAL]`. At the end of the output, append:

> "That was a generic run against default assumptions. Run `/litigation-legal:cold-start-interview` to get output calibrated to YOUR practice — your risk calibration, your landscape, your house style. 2 minutes."

**Conflicts gate — unbypassable.** Before building a claim chart, check `~/.claude/plugins/config/claude-for-legal/litigation-legal/matters/_log.yaml` for the matter slug. If the matter is not in `_log.yaml`, refuse and route:

> "I don't see [matter slug] in the matter log. Run `/litigation-legal:matter-intake` first so the conflicts check runs and the matter workspace is set up. I won't build a claim chart on a matter that hasn't been intaken — the conflicts check is the gate."

Do not proceed on a matter that has not been through intake. Intake runs the conflicts check and writes the `_log.yaml` row this skill reads.

---

## Mode selection

If neither `--patent` nor `--civil` was passed, ask before any charting work:

> Which kind of chart?
>
> 1. **Patent claim chart** — element-by-element mapping of claim limitations against an accused product (`--infringement`), prior art (`--invalidity`), or another party's chart (`--review`). For patent contentions, IPR petitions / responses, FTO charts.
> 2. **Civil element chart** — elements of a cause of action (or affirmative defense) mapped against the evidence. For complaint plausibility checks, discovery planning, MSJ prep, order-of-proof outlines.

Plus intake (common to both):

- **Side.** Asserting or defending? (In civil mode this flips the burden; in patent mode it flips infringement/invalidity framing.)
- **Jurisdiction / forum.** State and court — pattern instructions vary (CACI in California, NYPJI in New York, federal circuits' pattern charges, state-specific variations). In patent mode, Patent Local Rules vary (N.D. Cal., E.D. Tex., D. Del., ITC, PTAB). Flag which controls.
- **Phase.** Pre-filing, pleadings, discovery, MSJ, trial prep, post-trial. The chart is the same; the framing of the output changes.
- **Existing chart?** If `--review`, load it.

---

# MODE 1 — Patent claim chart

## Sub-modes

- `--infringement` — claim elements vs. accused product (PLR 3-1 infringement contentions, IPR/PGR response exhibits, complaint exhibits)
- `--invalidity` — claim elements vs. prior art (PLR 3-3 invalidity contentions, IPR/PGR petition exhibits, §102/§103 defenses)
- `--review` — audit a chart someone else produced

## Additional patent-mode intake

- **Patent number and asserted claims.** Which independent, which dependent. (Don't chart unasserted claims unless asked.)
- **Priority date.** Sets the §102 prior-art cutoff and, through each claim's effective filing date, determines whether the AIA or pre-AIA regime applies.
- **Existing constructions.** Markman order, stipulated constructions, constructions proposed in briefing.
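
The regime question in the priority-date intake can be sketched as a date check. The AIA first-inventor-to-file provisions reach an application that contains, or ever contained, a claim with an effective filing date on or after March 16, 2013. This is a minimal sketch: the function name and return labels are hypothetical, and it assumes the per-claim effective filing dates have already been worked out.

```python
from datetime import date

# Effective date of the AIA first-inventor-to-file provisions.
AIA_CUTOFF = date(2013, 3, 16)


def section_102_regime(claim_dates):
    """Suggest a regime label (hypothetical labels) from effective filing dates."""
    if not claim_dates:
        return "needs-evidence"
    on_or_after = [d >= AIA_CUTOFF for d in claim_dates]
    if all(on_or_after):
        return "AIA"
    if any(on_or_after):
        # Mixed dates: one later-dated claim pulls the application into the AIA.
        return "AIA (transitional; attorney review)"
    # Cancelled claims or parent applications could still change the answer.
    return "pre-AIA (confirm family history)"


label = section_102_regime([date(2012, 5, 1), date(2014, 1, 9)])
```

The all-early case carries a confirmation note because the current claim set alone cannot show what the application family once contained.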

## Patent-mode workflow

### Step 1: Parse the claims

Parse asserted independent claims into numbered elements. Handle:

- **Preamble.** Note whether it's limiting — a question of claim construction (*Catalina Marketing Int'l, Inc. v. Coolsavings.com, Inc.*, 289 F.3d 801 (Fed. Cir. 2002)). Flag `preamble-limiting: unresolved` unless the construction order resolves it.
- **Transitional phrase.** "Comprising" (open) / "consisting of" (closed) / "consisting essentially of" (semi-open). Affects whether additional unrecited elements defeat infringement.
- **Elements** separated by commas / semicolons, numbered `[1a]`, `[1b]`, `[1c]`. Keep numbering stable — it's the chart's spine.
- **Means-plus-function (§112(f))** — every "means for [function]" or non-structural functional term. Scope is the structure disclosed in the spec plus equivalents. Cite corresponding structure by col./line. If the spec fails to disclose structure, flag `indefinite-112f`.
- **Markush groups, Jepson claims, product-by-process, method-step order dependencies** — flag with a note on unusual construction rules.
- **Dependent claims** — reference parent; chart only the additional limitations. **Execute, don't gesture.** If asserted claims include dependents, produce the actual additional-limitation rows for each dependent in Step 4 — do not emit a note that dependents "should be charted."
- **Structural-term cognates — default to `construction-dependent`.** For each element that recites a structural noun with a common cognate in the prior art of the field, default the row's state to `literal-construction-dependent` (not `literal`) unless the spec expressly defines the term or an existing Markman order forecloses the ambiguity. These are the terms most commonly disputed at Markman — presuming a clean literal read under-flags the risk. Common cognate families to flag proactively:

  | Field | Cognate family (flag as `structural-term-cognate`) |
  |---|---|
  | Fasteners / anchors | barb / thread / projection / ridge / fin / tooth |
  | Fluidics / catheters | lumen / channel / bore / passage / conduit |
  | Mechanical housings | hub / boss / flange / collar / shoulder |
  | Fasteners / joints | socket / recess / pocket / cavity |
  | Electrical / electronic | contact / terminal / pad / lead |
  | Optical | lens / reflector / window / aperture |
  | Structural | wall / member / support / strut / rib |
  | Surfaces | surface / face / interface |

  This list is not exhaustive — if the claim recites a structural noun that could reasonably be read narrowly (pointed barb vs. any projection) or broadly (channel vs. any passage), flag `structural-term-cognate` in `_constructions` and default the row to `construction-dependent`. The attorney can demote it to `literal` after a Markman order or a definition in the spec forecloses the ambiguity.

Show the parse to the user. Confirm before mapping. A wrong parse poisons every row below it.
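
A first-pass parse to show the user might look like the sketch below. It assumes a semicolon-delimited claim with one transitional phrase and at most 26 elements, and it loads only two of the cognate families. The function name, the `means-plus-function` flag, and the sample claim are hypothetical.

```python
import re
from string import ascii_lowercase

TRANSITIONS = {
    "consisting essentially of": "semi-open",
    "consisting of": "closed",
    "comprising": "open",
}
# Assumption: two families only; a real run would load the whole table.
COGNATES = {
    "barb", "thread", "projection", "ridge", "fin", "tooth",
    "lumen", "channel", "bore", "passage", "conduit",
}


def parse_claim(number, text):
    """Split one claim into preamble, transition type, and numbered elements."""
    match = re.search(r"\b(" + "|".join(TRANSITIONS) + r")\b:?", text)
    if match is None:
        raise ValueError("no transitional phrase found; parse by hand")
    pieces = [p.strip(" .\n") for p in text[match.end():].split(";")]
    # Drop empty pieces and the conjunction that opens the last element.
    parts = [re.sub(r"^and\s+", "", p) for p in pieces if p]
    if len(parts) > len(ascii_lowercase):
        raise ValueError("more than 26 elements; parse by hand")
    elements = []
    for letter, part in zip(ascii_lowercase, parts):
        words = set(re.findall(r"[a-z]+", part.lower()))
        words |= {w[:-1] for w in words if w.endswith("s")}  # crude plural match
        flags = []
        if "means for" in part.lower():
            flags.append("means-plus-function")  # hypothetical flag name
        if words & COGNATES:
            flags.append("structural-term-cognate")
        elements.append({"id": f"{number}{letter}", "text": part, "flags": flags})
    return {
        "preamble": text[:match.start()].strip(" ,"),
        "preamble-limiting": "unresolved",
        "transition": TRANSITIONS[match.group(1)],
        "elements": elements,
    }


# Hypothetical claim text.
parsed = parse_claim(1, "An anchor comprising: a body; at least one barb "
                        "extending from the body; and means for engaging a driver.")
```

Comma-delimited claims, nested sub-elements, and nonce-word §112(f) terms are outside this sketch, which is one more reason the parse goes to the user before mapping.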

### Step 2: Claim construction check

Flag disputed terms:

- Coined terms or terms defined in the spec
- Terms with prosecution history (amendments, arguments, disavowals — *Phillips v. AWH Corp.*, 415 F.3d 1303 (Fed. Cir. 2005); *Festo* estoppel)
- Functional language ("configured to", "adapted to", "operable to")
- Relative terms ("substantially", "about") — definiteness risk under *Nautilus, Inc. v. Biosig Instruments, Inc.*, 572 U.S. 898 (2014)
- Computer-implemented terms — Alice / §101 exposure for invalidity

For each flagged term, state the construction(s) under which the mapping works and the construction(s) under which it fails. If a Markman order exists, apply it. If briefing is underway, chart under each side's proposed construction.
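
Functional and relative terms can be caught by a keyword pass; coined terms and prosecution-history terms need a read of the spec and file wrapper. A minimal sketch of the keyword pass, using only the example phrases listed in this step. The function name and category labels are hypothetical.

```python
import re

# Phrases come from the list in this step; category labels are hypothetical.
WATCH_TERMS = {
    "functional": ["configured to", "adapted to", "operable to"],
    "relative": ["substantially", "about"],
}


def flag_terms(element_text):
    """Return (term, category) pairs for watch-list terms found in an element."""
    hits = []
    for category, terms in WATCH_TERMS.items():
        for term in terms:
            # Word boundaries keep "about" from matching inside "roundabout".
            if re.search(rf"\b{re.escape(term)}\b", element_text, re.IGNORECASE):
                hits.append((term, category))
    return hits


hits = flag_terms("a plate configured to rest substantially flat")
```

Each hit still needs its two constructions written out: the one under which the mapping works and the one under which it fails.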

### Step 3: Map

For each element, for each target:

1. **Find evidence.** Accused product: documentation, manuals, data sheets, source code, teardowns, deposition testimony, expert reports. Prior art: column/line for US patents, paragraph for published apps, page/figure for NPL. For prior art, flag whether the reference qualifies (§102(a)(1), (a)(2), (b); AIA vs. pre-AIA cutoffs). If prior-art status isn't obvious, mark `prior-art-status: needs-evidence`.
2. **Quote verbatim.** Character-for-character. No paraphrase. Cut at sentence boundaries and mark elision.
3. **Characterize the mapping.**

   | Mapping | Meaning | Where |
   |---|---|---|
   | `literal` | Claim language reads on the accused feature / prior-art disclosure | Both |
   | `literal-construction-dependent` | Literal under X; fails under Y | Both |
   | `doe` | Equivalent (function-way-result or insubstantial differences) | Infringement only |
   | `anticipation` | Every element in a single reference, arranged as claimed (*Net MoneyIN, Inc. v. VeriSign, Inc.*, 545 F.3d 1359 (Fed. Cir. 2008)) | Invalidity only |
   | `obviousness-combination` | Secondary reference supplies the missing element; motivation to combine required under *KSR Int'l Co. v. Teleflex Inc.*, 550 U.S. 398 (2007) | Invalidity only |
   | `partial` | Some of the element is present | Both |
   | `not-found` | Element not present | Both |
   | `needs-evidence` | Can't tell from available material | Both |
   | `construction-dependent` | Turns on how a disputed term is construed | Both |

4. **State per cell.** `mapped` / `mapped-doe` / `partial` / `not-found` / `needs-evidence` / `construction-dependent` / `anticipation` / `obviousness-combination`.
5. **Flag open questions.** "This maps if [X]. Need [teardown / source code / deposition / expert] to confirm."

**No silent supplement.** Thin documentation means `needs-evidence`, not extrapolation from similar products.
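
The verbatim-quote rule in item 2 can be checked mechanically when the source text is available. A minimal sketch, assuming elisions are marked with `...` or `…` and the source has already been extracted to plain text. The function name and sample passage are hypothetical.

```python
import re


def quote_is_verbatim(quote, source):
    """True if every quoted fragment appears exactly, and in order, in source."""
    # Assumption: elisions are marked with "..." or the single ellipsis character.
    fragments = [f.strip() for f in re.split(r"\.\.\.|…", quote) if f.strip()]
    position = 0
    for fragment in fragments:
        index = source.find(fragment, position)
        if index < 0:
            return False  # paraphrased, altered, or out of order
        position = index + len(fragment)
    return bool(fragments)  # an empty quote supports nothing


# Hypothetical source passage.
source = "The barb angle is 18 degrees. The body is titanium. Tolerance is 2 degrees."
ok = quote_is_verbatim("The barb angle is 18 degrees. ... Tolerance is 2 degrees.", source)
```

The match is deliberately exact, so PDF line breaks or curly quotes will fail it. A failed check sends the cell back to the source; it does not justify loosening the quote.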

### Step 4: Dependent claims — execute, don't gesture

For each asserted dependent claim, produce an actual row (or set of rows) charting the additional limitation(s) against the target. Note the parent dependency: a dependent claim incorporates every limitation of its parent, so an infringement or prior-art mapping of the dependent holds only if the parent's elements also map. **Produce the rows, not a placeholder note that rows should be produced.**

If the user provided a list of asserted claims that includes dependents, the chart's output MUST contain rows for each of them. If the user gave only the independent claim and said "chart the independents for now," fine — then the output doesn't chart dependents, but it surfaces the dropped ones explicitly ("Asserted dependents [X, Y, Z] not charted in this run — request: rerun with `--include-dependents` or paste the dependent claim text"). Do not silently skip dependents.

A dependent-claim row format:

```markdown
| [#] | Element (verbatim) | Accused feature (or prior-art disclosure) | Evidence (pin-cited) | Mapping | State | Verified |
|---|---|---|---|---|---|---|
| 2 [add'l] | "wherein the barb extends at an angle of 15° to 30° from the body axis" | AnchorFast Mini barb angle 18° per [CM-AM-2026-03 Fig. 4 + §2.3] | [CM-AM-2026-03 §2.3] "barb angle 18° ±2°" | literal-construction-dependent | mapped | ☐ |
```
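
Both rules in this step (no silently skipped dependents, and a dependent maps only if its parents do) can be sketched as one check. It assumes infringement mode and a single parent per claim, so multiple-dependent claims are out of scope. The names and sample data are hypothetical.

```python
MAPPED = {"mapped", "mapped-doe"}


def claim_chain(claim, parent_of):
    """Return the claim followed by each ancestor up to the independent claim."""
    chain = [claim]
    while chain[-1] in parent_of:  # assumption: one parent per dependent claim
        chain.append(parent_of[chain[-1]])
    return chain


def dependent_report(asserted, parent_of, states):
    """Return (uncharted claims, {charted claim: all rows in its chain mapped})."""
    uncharted = [c for c in asserted if not states.get(c)]
    fully_mapped = {
        c: all(
            states.get(link) and all(s in MAPPED for s in states[link])
            for link in claim_chain(c, parent_of)
        )
        for c in asserted
        if c not in uncharted
    }
    return uncharted, fully_mapped


# Hypothetical chart: claim 3 depends from 2; claims 2 and 4 depend from 1.
uncharted, fully_mapped = dependent_report(
    asserted=[1, 2, 3, 4],
    parent_of={2: 1, 3: 2, 4: 1},
    states={1: ["mapped", "mapped"], 2: ["mapped"], 3: ["needs-evidence"]},
)
```

A non-empty `uncharted` list is what would fill the "Asserted dependents [X, Y, Z] not charted in this run" notice.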

### Step 4.5: DOE supplements — execute, don't gesture

For every element charted as `literal` where the accused feature is structurally similar but not literally identical — or every element where the `literal` mapping turns on a contested construction — produce a **paired DOE candidacy row** (infringement mode). Do not footnote "DOE analysis is separate" without producing the actual DOE mapping.

A DOE candidacy row adds a one-paragraph function-way-result sketch, flags prosecution history estoppel and dedication-to-the-public risks per element, and cites the evidence that would support the equivalent. If DOE is inapplicable (the element reads literally on the accused product beyond dispute), skip. If `literal` is construction-dependent and DOE would be the attorney's fallback under the narrower construction, produce the DOE row.

Format:

```markdown
| [#-DOE] | Element | Accused feature | Function-way-result | PH estoppel? | Dedication risk? | State |
|---|---|---|---|---|---|---|
| 1b-DOE | "at least one barb" | three-barb opposing-face array | function: resist withdrawal; way: mechanical engagement with cancellous bone; result: anchor remains seated under tensile load. | [needs-evidence: prosecution history] | [needs-evidence: disclosed-but-unclaimed alternatives in spec] | construction-dependent |
```

As with dependents: if the skill can't produce the DOE rows for a reason (no accused-product evidence to ground function-way-result, no prosecution history available), say so explicitly and route to `needs-evidence`. Do not skip DOE silently.
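
A pre-output check for missing pairs could look like this sketch. It relies on the `#-DOE` row ID convention from the format example; the function name, the `beyond_dispute` field, and the sample rows are hypothetical.

```python
def missing_doe_rows(rows):
    """Return the IDs of DOE rows that should exist but do not."""
    ids = {row["id"] for row in rows}
    missing = []
    for row in rows:
        if row["id"].endswith("-DOE"):
            continue  # this row is itself a DOE supplement
        contested = row["mapping"] == "literal-construction-dependent"
        # Hypothetical field; absent means not beyond dispute, which over-flags.
        arguable = row["mapping"] == "literal" and not row.get("beyond_dispute", False)
        doe_id = row["id"] + "-DOE"
        if (contested or arguable) and doe_id not in ids:
            missing.append(doe_id)
    return missing


missing = missing_doe_rows([
    {"id": "1a", "mapping": "literal", "beyond_dispute": True},
    {"id": "1b", "mapping": "literal-construction-dependent"},
    {"id": "1b-DOE", "mapping": "doe"},
    {"id": "1c", "mapping": "literal"},
])
```

Each ID returned needs either a DOE row or an explicit `needs-evidence` entry explaining why one could not be produced.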

### Step 5: Indirect, divided, willfulness (infringement only)

Flag, don't opine:

- **Induced (§271(b)):** *Commil USA, LLC v. Cisco Systems, Inc.*, 575 U.S. 632 (2015); *Global-Tech Appliances, Inc. v. SEB S.A.*, 563 U.S. 754 (2011)
- **Contributory (§271(c)):** component especially made or adapted for infringing use and not a staple article suitable for substantial noninfringing use
- **Divided / joint (§271(a)):** *Akamai Techs., Inc. v. Limelight Networks, Inc.*, 797 F.3d 1020 (Fed. Cir. 2015) (en banc); direction-or-control or joint-enterprise test
- **Willfulness:** *Halo Elecs., Inc. v. Pulse Elecs., Inc.*, 579 U.S. 93 (2016); discretionary enhancement of up to three times damages under §284

### Step 6: Invalidity thresholds (invalidity only)

For §102: every element in a single reference, arranged as claimed. Elements spread across references make a §103 theory, not anticipation.

For §103: primary reference + secondary reference(s) + documented motivation under *KSR*. Flag explicit teaching/suggestion/motivation, market or design-need motivation, reasonable expectation of success, and **secondary considerations** (*Graham v. John Deere Co.*, 383 U.S. 1 (1966)) — commercial success, long-felt need, failure of others, industry praise, copying.
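
The §102 / §103 split reduces to a coverage test over element IDs. A minimal sketch, assuming each reference already qualifies as prior art and that arrangement and motivation are attorney-supplied inputs. The function name, parameters, and sample references are hypothetical; the returned labels are the chart's own states.

```python
def invalidity_state(elements, disclosures, arranged_as_claimed, motivation_documented):
    """Suggest a claim-level state from which references disclose which elements."""
    required = set(elements)
    for ref, disclosed in disclosures.items():
        # Anticipation: one reference, every element, arranged as claimed.
        if required <= disclosed and ref in arranged_as_claimed:
            return "anticipation"
    covered = set().union(*disclosures.values()) & required
    if covered == required:
        # Full coverage without anticipation is a Section 103 theory at most.
        return "obviousness-combination" if motivation_documented else "needs-evidence"
    return "partial" if covered else "not-found"


# Hypothetical references: neither discloses all three elements alone.
refs = {"Ref A": {"1a", "1b"}, "Ref B": {"1c"}}
state = invalidity_state(["1a", "1b", "1c"], refs, set(), motivation_documented=False)
```

Coverage without documented motivation routes to `needs-evidence`, which keeps the missing *KSR* showing on the priority list. Secondary considerations are not modeled.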

Also flag:
- **§101** — *Alice Corp. Pty. Ltd. v. CLS Bank Int'l*, 573 U.S. 208 (2014); *Mayo Collaborative Servs. v. Prometheus Labs., Inc.*, 566 U.S. 66 (2012)
- **§112 ¶ 1** — written description, enablement (*Amgen Inc. v. Sanofi*, 598 U.S. 594 (2023))
- **§112 ¶ 2** — definiteness (*Nautilus*, supra)
- **§112 ¶ 6** — means-plus-function structure
- **Unenforceability** — inequitable conduct, prosecution laches, assignor/licensee estoppel (attorney-only flags)

Invalidity must be shown by clear and convincing evidence — *Microsoft Corp. v. i4i Ltd. P'ship*, 564 U.S. 91 (2011). Prima facie in a chart is not proof at trial.

### Step 7 (review sub-mode): Audit

For each row: is the mapping supported? Is the pin cite accurate? Is the element fully accounted for? What's the strongest counter? What's the rebuttal opportunity? Output verdicts per row (`supported` / `weak` / `unsupported`) and the chart's vulnerabilities.

## Patent-mode guardrails (in addition to shared guardrails)

- **Rule 11 / Patent Local Rule.** Infringement and invalidity contentions require a reasonable inquiry and a non-frivolous basis. A chart out of this skill is a draft, not a contention.
- **Claim construction candor.** Every construction-dependent row states the construction assumed and the construction under which the mapping fails.
- **DOE candor.** A DOE mapping is not equivalent to a literal one. Flag prosecution history estoppel and dedication-to-the-public risks per element.
- **Indirect is separate.** Don't fold induced / contributory into direct-infringement rows.
- **Invalidity burden on the chart.** State the clear-and-convincing standard.

---

# MODE 2 — Civil element chart

Map the elements of a cause of action (or affirmative defense) against the evidence. The killer outputs are (a) a chart that says what evidence goes with what element and (b) a gap list that tells the attorney what's missing.

## Workflow

### Step 1: Identify the claim(s)

- What cause of action? (Or defense?) If multiple counts, chart each separately.
- Which side? Plaintiff's prima facie case, defendant's affirmative defense, defendant's challenge to plaintiff's prima facie case (MSJ mode). Read `## Side` in the practice profile for the default — `plaintiff` defaults to mapping the prima facie case (proving the elements); `defense` defaults to mapping gaps and affirmative defenses (disproving or avoiding the elements). Confirm the posture matches this matter before starting.
- Which jurisdiction? State and court. **Elements and pattern-instruction language vary by jurisdiction.** The template library is a baseline; the controlling pattern instruction or statute controls.
- Which pleading? Load the complaint / counterclaim / answer so the chart tracks the counts actually pleaded, not a generic version.

### Step 2: Load the elements

Three paths:

**(a) Template library.** Reference `references/element-templates.md` (in this skill's directory). Baseline elements for common causes of action and common affirmative defenses, with citations to the Restatement / pattern instructions and a jurisdiction caveat. Select the template that matches the pleaded count.

**(b) Custom.** User defines elements, or pastes a jury instruction / statute / a count from the complaint to parse. Parse into numbered elements.

**(c) Affirmative defenses.** Also support mapping defenses — statute of limitations, laches, estoppel, waiver, unclean hands, release, accord and satisfaction, failure to mitigate, comparative fault, contributory negligence, assumption of risk, etc. Defenses have their own elements the defendant must prove (or, for some, the plaintiff must negate once raised).

**Jurisdiction-specific formulations: surface proactively.** If the practice profile's `## Company profile → Core jurisdictions` or the active matter's `matter.md` names **Delaware, New York, or California** (the three most common commercial fora), show the state-specific formulation alongside the baseline. Do not ask "does your jurisdiction add/drop/reword" first. The user shouldn't have to teach the skill the local rule; the skill should offer it and let the user choose.

Divergences to surface without being asked (non-exhaustive — add to this list as patterns recur):

| Cause of action / defense | Baseline (Restatement / pattern) | Jurisdiction-specific formulation |
|---|---|---|
| Breach of contract | 4 elements (contract, performance, breach, damages; CACI 303) | **DE:** 3 elements — contractual obligation, breach, damages (causation folded into breach) per *VLIW Tech., LLC v. Hewlett-Packard Co.*, 840 A.2d 606 (Del. 2003). **DE adds a 5th element** — no adequate remedy at law — when the claim seeks specific performance. |
| Breach of contract — goods | Common-law breach elements | **If goods + U.C.C. Article 2 jurisdiction (all 50 states except LA):** load U.C.C. breach elements (conforming tender, acceptance / rejection / revocation, cure, cover, seller's remedies). Present both; let user pick. |
| Breach of contract — multi-lot goods / installment contract | Common-law breach or U.C.C. § 2-711 (single-delivery breach framework) | **Installment contracts under U.C.C. § 2-612** — "substantial impairment of the value of the installment" replaces the perfect-tender rule; aggregate breach requires "substantial impairment of the value of the whole contract." If the contract calls for goods to be delivered in separate lots (multiple shipments, deliveries), default to § 2-612 framing — it is the governing regime and the analysis is materially different from single-delivery breach. Flag for signer: "This is drafted as an installment contract under § 2-612 — confirm that characterization matches the contract's delivery structure." |
| Negligence | 4 elements (duty, breach, causation, damages; Restatement (Second) Torts § 281) | **CA:** follow CACI No. 400 formulation (negligence per se per CACI 418 when applicable). **NY:** PJI 2:10 formulation — slightly different language on proximate cause. |
| Negligent misrepresentation | Restatement (Second) Torts § 552 — justifiable reliance, pecuniary loss | **NY:** requires **contemporaneous privity** or a relationship "so close as to approach that of privity" per *Credit Alliance Corp. v. Arthur Andersen & Co.*, 65 N.Y.2d 536 (1985). |
| Fraud | 9 elements (often condensed to 5 — representation, materiality, knowledge of falsity, intent to induce, justifiable reliance, damages) | **DE:** 5 elements per *Stephenson v. Capano Dev.*, 462 A.2d 1069 (Del. 1983). **CA:** CACI 1900 formulation — 5 elements with reliance being "justifiable." **NY:** requires pleading with particularity under CPLR 3016(b), and scienter is a distinct element. |
| Breach of fiduciary duty | Restatement / common law — fiduciary duty, breach, damages | **DE:** the most-developed body of fiduciary-duty law (*Aronson v. Lewis*, *Cede & Co. v. Technicolor*, *In re Trados*) — default to the Delaware formulation for any DE-entity matter regardless of forum. |

When a jurisdiction-specific formulation differs materially from the baseline, the chart opens with a one-line callout:

> **Jurisdiction note:** You told me this is a [DE/NY/CA] matter. Here's how [jurisdiction]'s formulation differs from the baseline: [divergence]. The chart below uses the [jurisdiction] formulation. If that's wrong, say so and I'll reload.

Confirm the element list with the user before mapping. If the user's jurisdiction isn't DE/NY/CA, ask: "Does your jurisdiction's pattern instruction add / drop / reword any of these?" If yes, use their version.

### Step 3: Map

For each element:

- **Evidence supporting** — what proves this element? Cite the source with a pin cite.
  - Deposition testimony — `[Doe Dep. 42:15–43:7]`
  - Declaration — `[Smith Decl. ¶ 12]`
  - Produced document — `[DEF00012345 at 3]`
  - Admission — `[Def.'s Resp. to RFA No. 5]`
  - Exhibit — `[Trial Ex. 14 at 2]`
  - Expert report — `[Jones Expert Rep. at 18]`
  - Discovery response — `[Pl.'s Resp. to Interrog. No. 8]`
  - Statute / case — for purely legal elements
- **Verbatim quote** where the evidence is testimonial or documentary. No paraphrase.
- **Evidence contradicting** — what cuts the other way? Cite it. This is the row's vulnerability.
- **Strength** — `strong` / `moderate` / `weak` / `none`. Keep it simple. Over-calibrated strength scores are noise; `weak` and `none` are the rows that matter.
- **State per cell** — `supported` / `partial` / `disputed` / `gap` / `needs-discovery`.
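
The pin-cite formats above are regular enough for a format check before output. A minimal sketch: the patterns are inferred from the examples in this step, and the function name and labels are hypothetical. A match shows only that a cite has a pin, not that the pin is accurate.

```python
import re

# Assumption: patterns generalized from the sample cites; house style may differ.
PIN_FORMATS = {
    "deposition": r"\[.+ Dep\. \d+:\d+([–-](\d+:)?\d+)?\]",
    "declaration": r"\[.+ Decl\. ¶¶? \d+([–-]\d+)?\]",
    "produced-document": r"\[[A-Z]+\d+ at \d+\]",
    "admission": r"\[.+ Resp\. to RFA No\. \d+\]",
    "exhibit": r"\[Trial Ex\. \d+ at \d+\]",
    "expert-report": r"\[(.+ )?Expert Rep\. at \d+\]",
    "interrogatory": r"\[.+ Resp\. to Interrog\. No\. \d+\]",
}


def pin_cite_kind(cite):
    """Return the matching format name, or None if the cite lacks a known pin."""
    for kind, pattern in PIN_FORMATS.items():
        if re.fullmatch(pattern, cite):
            return kind
    return None


kind = pin_cite_kind("[Doe Dep. 42:15–43:7]")
```

A `None` result (for example, `[Doe Dep.]` with no page:line) marks a cell to fix or flag for the reviewer.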

### Step 4: Gap detection — the killer output

After mapping, produce a gap list. This is the point of the chart.

> **Elements with thin or no evidence:** [list]
>
> - If asserting (plaintiff): these defeat your complaint's plausibility (Iqbal/Twombly), your MSJ opposition, or your case at trial. Close them before the next motion.
> - If defending: these are your MSJ targets and your directed-verdict motion. The plaintiff has to prove each element; a gap is a defense.
> - If pre-discovery: these are your discovery priorities — the depositions, document requests, and interrogatories that turn a gap into `supported` or confirm `none`.

Gap detection is not a conclusion about the merits. It's a map of where the case is light.
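
One way to derive the list from the Step 3 columns is sketched below. Sorting weakest-first is this sketch's own choice. The names are hypothetical, and the sample rows are adapted from the civil-mode example under Output.

```python
from dataclasses import dataclass

GAP_STATES = {"gap", "needs-discovery"}
STRENGTH_RANK = {"none": 0, "weak": 1, "moderate": 2, "strong": 3}


@dataclass
class Row:
    number: int
    element: str
    strength: str
    state: str


def gap_list(rows):
    """Return rows in a gap state or with weak/no evidence, weakest first."""
    thin = [r for r in rows if r.state in GAP_STATES or r.strength in ("weak", "none")]
    return sorted(thin, key=lambda r: (STRENGTH_RANK[r.strength], r.number))


gaps = gap_list([
    Row(1, "Existence of a contract", "strong", "supported"),
    Row(2, "Plaintiff's performance", "moderate", "disputed"),
    Row(3, "Defendant's breach", "none", "gap"),
    Row(4, "Causation", "none", "needs-discovery"),
])
```

A `disputed` row with moderate support stays off the list because it has evidence; it belongs in the conclusion line's list of disputed elements.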

### Step 5: Phase-aware framing

Ask the phase. Same chart; different framing on the output:

- **Pre-filing / pleadings.** Does the complaint plausibly allege each element (*Ashcroft v. Iqbal*, 556 U.S. 662 (2009); *Bell Atl. Corp. v. Twombly*, 550 U.S. 544 (2007))? Any element pleaded on information and belief without factual support is a 12(b)(6) target. In state court, check the forum's own pleading standard.
- **Discovery.** For each `gap` or `needs-discovery` element, what discovery is needed? Which witnesses, which document custodians, which interrogatories, which RFAs.
- **MSJ.** For each element, is there a genuine dispute of material fact? A `supported` cell for the movant with no contradicting evidence is summary-judgment ammunition; a `disputed` cell is MSJ-defeating.
- **Trial.** Order of proof. Which witness proves element 1, which exhibit proves element 2, who authenticates, what's the foundation. The chart becomes the trial outline.

### Step 6 (review sub-mode): Audit

For an opposing party's MSJ brief, a motion to dismiss, or outside counsel's draft: for each element, does their cited evidence actually prove it? Where is their chart thin? What's your strongest counter?

## Civil-mode guardrails (in addition to shared guardrails)

- **Jurisdiction.** The element list is a baseline. Always confirm the controlling pattern instruction (CACI, NYPJI, federal circuit pattern charge, etc.) or statute. State the source on the chart's `_elements` sheet.
- **Pleaded counts only.** Chart what's actually pleaded. Don't add a count the complaint doesn't allege just because the facts might support it — that's a different analysis.
- **Affirmative defenses.** If mapping defenses, note whether the burden is on the defendant (most) or whether raising the defense shifts a burden to the plaintiff.
- **"Gap" ≠ "case over."** A gap is a lead. Discovery, a declaration, or an expert report can close it. The chart shows where to dig.

---

# Shared chassis (both modes)

## Output

Prepend the work-product header from `~/.claude/plugins/config/claude-for-legal/litigation-legal/CLAUDE.md` `## Outputs`.

### Markdown table (always)

One table per claim / defense / patent-claim per target.

**Patent mode example:**

```markdown
| [#] | Element (verbatim) | Accused feature | Evidence (pin-cited) | Mapping | State | Verified |
|---|---|---|---|---|---|---|
| 1a | "a processor configured to..." | SoC per datasheet | [Datasheet p. 7] "..." | literal-construction-dependent | mapped | ☐ |
| 1b | "means for [function]" (§112(f)) | [alleged equiv.] | [source, file.c:124] "..." | needs-evidence | needs-evidence | ☐ |
```

**Civil mode example:**

```markdown
| [#] | Element | Evidence supporting (pin-cited) | Evidence contradicting | Strength | State | Verified |
|---|---|---|---|---|---|---|
| 1 | Existence of a contract | [Ex. 3, MSA § 1; Smith Dep. 22:4–14] | none | strong | supported | ☐ |
| 2 | Plaintiff's performance | [Jones Decl. ¶¶ 4–9] | [Doe Dep. 101:3–11: "they never delivered Phase 2"] | moderate | disputed | ☐ |
| 3 | Defendant's breach | — | [Doe Dep. 101:3–11] | none | gap | ☐ |
| 4 | Causation | — | — | none | needs-discovery | ☐ |
| 5 | Damages | [Expert Rep. at 18 — $2.4M lost profits] | [Def.'s Expert Rep. at 6 — critiques methodology] | moderate | disputed | ☐ |
```

Follow each table with:
- **Defenses / thresholds** (patent mode: invalidity / indirect / willfulness flags; civil mode: affirmative-defense flags, plus Iqbal/Twombly flags at the pre-pleading stage)
- **Gap list** (civil mode) / **needs-evidence list** (patent mode): **the priority output**
- **What cuts which way (summary)**: strongest elements, weakest elements
- **Conclusion line**: *"This skill does not conclude."* Elements mapped/supported: [list]. Elements needing evidence / in a gap state: [list]. Elements construction-dependent (patent) / disputed (civil): [list]. Attorney judgment required.
- **Citation verification**: every pin cite, case, column/line, and deposition page:line must be verified against the source.
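
A minimal sketch of the civil-mode table, gap list, and conclusion line, to show how all three can derive from one set of rows. `Row`, `cell`, `render_table`, `gap_list`, and `conclusion_line` are hypothetical names. Two groupings are assumptions: `needs-discovery` is listed with `gap`, and `partial` is listed with `disputed`.

```python
from dataclasses import dataclass

# Assumption: these groupings are illustrative, not prescribed by the skill.
GAP_STATES = {"gap", "needs-discovery"}
DISPUTED_STATES = {"disputed", "partial"}

HEADER = (
    "| [#] | Element | Evidence supporting (pin-cited) "
    "| Evidence contradicting | Strength | State | Verified |"
)
DIVIDER = "|---|---|---|---|---|---|---|"


@dataclass
class Row:
    """Hypothetical record for one civil element."""
    num: str
    element: str
    supporting: str
    contradicting: str
    strength: str
    state: str


def cell(text: str) -> str:
    """Collapse whitespace and escape pipes so a quote cannot break the table."""
    return " ".join(text.split()).replace("|", "\\|")


def render_table(rows: list[Row]) -> str:
    """Render the markdown table; Verified always starts unchecked."""
    lines = [HEADER, DIVIDER]
    for r in rows:
        values = [r.num, r.element, r.supporting, r.contradicting,
                  r.strength, r.state, "☐"]
        lines.append("| " + " | ".join(cell(v) for v in values) + " |")
    return "\n".join(lines)


def gap_list(rows: list[Row]) -> list[Row]:
    """Return the rows that make up the priority output."""
    return [r for r in rows if r.state in GAP_STATES]


def conclusion_line(rows: list[Row]) -> str:
    """List element numbers by state without deciding anything."""
    def nums(states: set[str]) -> str:
        return ", ".join(r.num for r in rows if r.state in states) or "none"

    supported = nums({"supported"})
    gaps = nums(GAP_STATES)
    disputed = nums(DISPUTED_STATES)
    return (
        f"This skill does not conclude. Elements supported: {supported}. "
        f"Elements in a gap state: {gaps}. Elements disputed: {disputed}. "
        "Attorney judgment required."
    )
```

Deriving the lists from the same rows keeps the table and the conclusion line from drifting apart. Because `cell` alters whitespace, the unmodified quote belongs in the sources file.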

### CSV (always)

Two files per chart:
- `[chart-slug].csv` — values
- `[chart-slug]_sources.csv` — verbatim quotes, pin cites, notes

**CSV / spreadsheet cell safety.** Before writing any cell value, check the first character. If it is `=`, `+`, `-`, `@`, tab (`\t`), or carriage return (`\r`), prepend a single apostrophe (`'`) so Excel/Sheets does not interpret the value as a formula. Apply the prefix in CSV, XLSX, and Sheets outputs, and log each affected cell so the reviewer can see which quotes were neutralized.

Verbatim evidence from adversarial sources (opposing counsel's contentions, competitor product manuals, third-party prior art, scraped web pages, deposition transcripts, discovery productions) can contain strings that a spreadsheet will execute as formulas (`=HYPERLINK(...)`, `=cmd|...!A1`, `+WEBSERVICE(...)`), turning the chart into a data-exfiltration or remote-code-execution (RCE) vector when an attorney opens it. RFC 4180 quoting alone does not defeat this, because the leading `=` is still interpreted.
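
A minimal sketch of neutralize-then-write for the two CSV files, assuming every cell is already a string. `neutralize`, `write_csv`, `write_chart`, and the `(row, column)` log format are hypothetical.

```python
import csv
from pathlib import Path

# Leading characters a spreadsheet may treat as the start of a formula.
TRIGGERS = ("=", "+", "-", "@", "\t", "\r")


def neutralize(value: str) -> tuple[str, bool]:
    """Return the safe value and whether the apostrophe was added."""
    if value.startswith(TRIGGERS):
        return "'" + value, True
    return value, False


def write_csv(path: Path, rows: list[list[str]]) -> list[tuple[int, int]]:
    """Write rows and return the 1-indexed (row, column) of each changed cell."""
    log = []  # assumption: log format is illustrative
    with path.open("w", newline="", encoding="utf-8") as handle:
        writer = csv.writer(handle)
        for r, row in enumerate(rows, start=1):
            safe_row = []
            for c, value in enumerate(row, start=1):
                text, changed = neutralize(value)
                safe_row.append(text)
                if changed:
                    log.append((r, c))
            writer.writerow(safe_row)
    return log


def write_chart(
    folder: Path,
    slug: str,
    values: list[list[str]],
    sources: list[list[str]],
) -> dict[str, list[tuple[int, int]]]:
    """Write the values file and its _sources companion; return logs by filename."""
    files = ((f"{slug}.csv", values), (f"{slug}_sources.csv", sources))
    return {name: write_csv(folder / name, rows) for name, rows in files}
```

The check is deliberately blunt: a negative number such as `-500` is also prefixed and becomes text. The log lets the reviewer tell an added apostrophe from one that was in the source.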

### Spreadsheet (Excel or Sheets)

Ask which tool the team works in. Use the pattern from `corporate-legal`'s `tabular-review` skill (same cell-level citation model, state-based color coding, `Verified` column, and schema sheet):

- One row per element (or element × target if comparing multiple targets)
- Each evidence column paired with a hidden source column containing the verbatim quote and pin cite; cell comments (Excel) or notes (Sheets) surface the quote on hover
- Color coding by state:
  - *Patent:* white = `mapped`, yellow = `construction-dependent` / `partial` / DOE, orange = `needs-evidence`, red = `not-found`
  - *Civil:* white = `supported`, yellow = `partial` / `disputed`, orange = `needs-discovery`, red = `gap`
- `Verified` column per evidence column, blank by default — reviewer marks it
- `_elements` sheet documenting the element source: pattern jury instruction (CACI No. X, NYPJI §Y, federal circuit pattern charge), statute (cite), Restatement section, or patent-claim parse. This is what makes the chart auditable — a reader can see where the elements came from.
- `_gaps` sheet listing every `gap`, `needs-evidence`, or `needs-discovery` row with what's still needed
- For patent mode only: `_claim-parse` sheet (element decomposition), `_constructions` sheet (disputed terms and assumed constructions)
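
The color coding and the `_gaps` sheet can be sketched independently of any spreadsheet library. `color_for`, `gaps_sheet`, the row keys (`num`, `element`, `state`, `needed`), and the `_gaps` column headings are assumptions.

```python
STATE_COLORS = {
    "patent": {
        "mapped": "white",
        "construction-dependent": "yellow",
        "partial": "yellow",
        "mapped-doe": "yellow",
        "needs-evidence": "orange",
        "not-found": "red",
    },
    "civil": {
        "supported": "white",
        "partial": "yellow",
        "disputed": "yellow",
        "needs-discovery": "orange",
        "gap": "red",
    },
}

GAP_SHEET_STATES = {"gap", "needs-evidence", "needs-discovery"}


def color_for(mode: str, state: str) -> str:
    """Look up the fill color; reject states that have no color assigned."""
    try:
        return STATE_COLORS[mode][state]
    except KeyError:
        raise ValueError(f"no color for mode/state: {mode}/{state}") from None


def gaps_sheet(rows: list[dict[str, str]]) -> list[list[str]]:
    """Build the _gaps sheet: a header row plus one row per open element."""
    sheet = [["#", "Element", "State", "Still needed"]]  # hypothetical headings
    for row in rows:
        if row["state"] in GAP_SHEET_STATES:
            sheet.append([row["num"], row["element"], row["state"], row["needed"]])
    return sheet
```

Raising on a state with no color matters because a silent default to white would make an unclassified element look `mapped` or `supported`.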

Apply the apostrophe-prefix neutralization to every cell written into the spreadsheet.

Prepend the work-product header as the top row. Alongside it, include:

> This chart is derived from source documents that may be privileged, confidential, or both. It inherits the sources' privilege and confidentiality status — distribution beyond the privilege circle can waive privilege. Store with the matter's privileged files and make distribution decisions deliberately. Nothing in this chart has been filed or served; it is a draft for attorney review.

### Filename and location

- Patent infringement: `claim-chart-infringement-[patent#]-claim[#]-[target]-YYYY-MM-DD.{md,csv,xlsx}`
- Patent invalidity: `claim-chart-invalidity-[patent#]-claim[#]-[ref]-YYYY-MM-DD.{md,csv,xlsx}`
- Civil: `element-chart-[count-slug]-[side]-YYYY-MM-DD.{md,csv,xlsx}`
- Review: `chart-review-[subject]-YYYY-MM-DD.{md,csv,xlsx}`

If matter workspaces are enabled and a matter is active, write to `~/.claude/plugins/config/claude-for-legal/litigation-legal/matters/<matter-slug>/claim-charts/` and append a one-line entry to the matter's `history.md`. Otherwise, write to `~/.claude/plugins/config/claude-for-legal/litigation-legal/claim-charts/`. Surface the path either way.
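
A minimal sketch of the naming patterns and folder choice. `slugify`, `chart_stem`, `chart_folder`, and the slug rule (lowercase, non-alphanumeric runs become hyphens) are assumptions; `None` stands for "no active matter."

```python
import re
from datetime import date
from pathlib import Path
from typing import Optional

BASE = Path("~/.claude/plugins/config/claude-for-legal/litigation-legal")

PATTERNS = {
    "infringement": "claim-chart-infringement-{patent}-claim{claim}-{target}",
    "invalidity": "claim-chart-invalidity-{patent}-claim{claim}-{ref}",
    "civil": "element-chart-{count}-{side}",
    "review": "chart-review-{subject}",
}


def slugify(text: str) -> str:
    """Assumed slug rule; it also strips path separators from user input."""
    return re.sub(r"[^a-z0-9]+", "-", text.lower()).strip("-")


def chart_stem(kind: str, on: date, **parts: str) -> str:
    """Return the filename without its extension (md, csv, or xlsx)."""
    cleaned = {key: slugify(value) for key, value in parts.items()}
    return f"{PATTERNS[kind].format(**cleaned)}-{on.isoformat()}"


def chart_folder(matter_slug: Optional[str], base: Path = BASE) -> Path:
    """Use the matter's folder when one is active, else the shared folder."""
    root = base.expanduser()
    if matter_slug:
        return root / "matters" / matter_slug / "claim-charts"
    return root / "claim-charts"
```

With hypothetical inputs, `chart_stem("civil", date(2025, 1, 31), count="Breach of Contract", side="Plaintiff")` returns `element-chart-breach-of-contract-plaintiff-2025-01-31`.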

## Summary readout

After the chart is written, give a one-screen readout:

- Claim(s) / count(s) / patent claim(s), target(s), jurisdiction, phase
- Elements charted · supported/mapped · partial · disputed · gap / needs-evidence · not-found
- The gap list (civil) or needs-evidence list (patent) — **this is the priority list**
- Where the output files are
- Reminder: every cell is a lead. The chart is a draft, not a contention / brief / order of proof.
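
The counts line of the readout can be sketched as a tally over element states. `counts_line` and `BUCKETS` are hypothetical names; counting `needs-discovery` with `gap / needs-evidence` and reporting unlisted states as "other" are assumptions.

```python
from collections import Counter

BUCKETS = [
    ("supported/mapped", {"supported", "mapped"}),
    ("partial", {"partial"}),
    ("disputed", {"disputed"}),
    # Assumption: needs-discovery is counted in this bucket.
    ("gap / needs-evidence", {"gap", "needs-evidence", "needs-discovery"}),
    ("not-found", {"not-found"}),
]


def counts_line(states: list[str]) -> str:
    """Summarize one state per element; bucket counts sum to the total."""
    tally = Counter(states)
    parts = [f"{len(states)} elements charted"]
    bucketed = 0
    for label, members in BUCKETS:
        count = sum(tally[state] for state in members)
        bucketed += count
        parts.append(f"{count} {label}")
    # Surface anything outside the buckets instead of dropping it.
    if bucketed < len(states):
        parts.append(f"{len(states) - bucketed} other")
    return " · ".join(parts)
```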

## Non-lawyer gate

If the Role under `## Who's using this` is Non-lawyer:

> This chart is a research draft, not a legal filing. Serving contentions, filing a brief, or relying on this for a merits opinion has Rule 11 and substantive legal consequences. An attorney in the relevant jurisdiction must review before this is used for any legal purpose.
>
> Here's a one-page brief to bring to an attorney:
>
> [Generate: claim / patent, side, jurisdiction, phase, elements, supported / gap / needs-discovery counts, the three most load-bearing open questions.]

Deliver the chart alongside the brief.

## Shared guardrails — checklist

- **Citation verification.** Every pin cite (column/line, page, deposition page:line, Bates, ¶) is a claim about the source. The attorney verifies. The skill does not fabricate cites — if a cite cannot be produced, the cell is `needs-evidence` or `gap`.
- **Source attribution.** Every verbatim quote has its source in the companion CSV and the spreadsheet's hidden source column. A quote without a source is not evidence.
- **No silent supplement.** Thin evidence means `needs-evidence` / `gap`, not "extrapolate." Do not fill from web search, training data, or "how these cases usually go" to close a gap.
- **Matter workspace check.** Confirm the active matter before writing. Never write matter A's chart into matter B's folder.
- **Decision posture.** When uncertain whether an element is met, flag; do not decide. `partial` tells the attorney what part is missing.
- **Formula injection.** Every cell written to CSV / XLSX / Sheets is checked for leading `=`, `+`, `-`, `@`, `\t`, `\r` and prefixed with `'`. Default: neutralize-then-write.
- **Elements are jurisdiction-specific.** The template library is a baseline. The jurisdiction's pattern instruction or statute controls.
- **A chart is not a brief, a filing, or a contention.** Every output is a draft.
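
Some of these guardrails are mechanical and can be checked before anything is written. A minimal sketch, assuming a hypothetical `Cell` record and hypothetical `check_cells` and `in_matter_folder` helpers.

```python
from dataclasses import dataclass
from pathlib import Path

# The citation guardrail names the first two states; the civil-mode
# example also shows a needs-discovery row with no cite.
UNCITED_OK = {"needs-evidence", "gap", "needs-discovery"}


@dataclass
class Cell:
    """Hypothetical evidence cell."""
    element: str
    state: str
    quote: str = ""
    pin_cite: str = ""
    source: str = ""


def check_cells(cells: list[Cell]) -> list[str]:
    """Report guardrail violations; never fill in or repair a cell."""
    problems = []
    for c in cells:
        # Source attribution: a quote without a source is not evidence.
        if c.quote and not c.source:
            problems.append(f"{c.element}: quote has no source")
        # Citation rule: an uncited cell must stay in an open state.
        if not c.pin_cite and c.state not in UNCITED_OK:
            problems.append(f"{c.element}: state '{c.state}' has no pin cite")
    return problems


def in_matter_folder(out_dir: Path, matter_slug: str) -> bool:
    """Matter workspace check: the path must end in the active matter's folder."""
    return out_dir.parts[-3:] == ("matters", matter_slug, "claim-charts")
```

These checks confirm only that a cite and a source are present. Whether the cite is accurate remains the attorney's verification.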

---

## Relationship to other skills

- `ip-legal:infringement-triage` (patent mode): the first-pass flag list. This skill is the full chart that comes next.
- `ip-legal:fto-triage`: FTO uses the same mechanics from the posture of a potentially accused party. When evaluating your own side's product against a third-party patent, route to FTO and use this skill's format.
- `corporate-legal:tabular-review`: the underlying cell-level citation and verification-state pattern. A claim / element chart is a specialized tabular review.
- `litigation-legal:chronology`: the chronology is the timeline; the element chart is the proof matrix. A chronology entry often becomes a cell's evidence cite.
- `litigation-legal:deposition-prep`: a `needs-discovery` cell often becomes a depo topic. After a depo, new testimony fills cells.
- `litigation-legal:brief-section-drafter`: an MSJ brief's fact section is often built directly from the supported rows of an element chart.

---

## Close with the next-steps decision tree

End with the next-steps decision tree per CLAUDE.md `## Outputs`. Customize the options to what this skill just produced — the five default branches (draft the X, escalate, get more facts, watch and wait, something else) are a starting point, not a lock-in. The tree is the output; the lawyer picks.

## What this skill does not do

- **It does not conclude.** Not infringement, not non-infringement, not liability, not non-liability. Ever.
- **It does not decide claim construction** (patent) or **the controlling elements** (civil). It flags disputed terms / baseline elements and charts under stated assumptions.
- **It does not meet the clear-and-convincing burden for invalidity** or **the preponderance standard at trial**. It produces a prima facie draft for attorney review.
- **It does not substitute for expert analysis.** Source code review, teardowns, and the work of technical and damages experts are separate work products; this chart routes to them and does not replace them.
- **It does not serve, file, or sign anything.** Every output is a draft. An attorney serves and files.
- **It does not extrapolate.** If the evidence isn't there, the cell is `needs-evidence` / `gap` — never a guess.
