# Cause-of-Action Element Templates

Baseline element lists for common civil causes of action and affirmative defenses. **These are a baseline, not the controlling law.** The elements in the user's jurisdiction control, as stated in the governing statute or the pattern jury instruction (CACI in California, NYPJI in New York, the federal circuit's pattern charge, or another state-specific pattern). Always confirm before mapping.

Every template here says which source the baseline came from. The `_elements` sheet in the chart should record which template was used and the jurisdiction-specific source the user confirmed.

---

## How to use

1. Pick the template that matches the pleaded count.
2. Confirm with the user: "Does your jurisdiction's pattern instruction add, drop, or reword any of these?"
3. If yes, edit the list before mapping.
4. Record on the `_elements` sheet: template used, pattern instruction or statute consulted, any jurisdiction-specific modifications.
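
The steps above can be sketched as a small record that starts from a copy of the template and logs every add, drop, or rewording, so the `_elements` sheet shows exactly how the baseline was changed. This is a minimal sketch: the class name, field names, and the sample modification are hypothetical, not the sheet's actual schema.

```python
from dataclasses import dataclass, field


@dataclass
class ElementsRecord:
    """Hypothetical shape of one count's entry on the `_elements` sheet."""

    template: str
    source_consulted: str
    elements: list[str]
    modifications: list[str] = field(default_factory=list)

    def add(self, position: int, text: str) -> None:
        """Insert a new element at a 1-indexed position and log it."""
        self.elements.insert(position - 1, text)
        self.modifications.append(f"added {position}: {text}")

    def drop(self, position: int) -> None:
        """Remove the element at a 1-indexed position and log it."""
        removed = self.elements.pop(position - 1)
        self.modifications.append(f"dropped {position}: {removed}")

    def reword(self, position: int, text: str) -> None:
        """Replace an element's wording and log the old and new text."""
        old = self.elements[position - 1]
        self.elements[position - 1] = text
        self.modifications.append(f"reworded {position}: {old} -> {text}")


BREACH_OF_CONTRACT = [
    "Existence of a contract",
    "Plaintiff's performance or excuse for nonperformance",
    "Defendant's breach",
    "Causation",
    "Damages",
]

# Copy the baseline so edits for one matter never alter the template itself.
record = ElementsRecord(
    template="Breach of contract",
    source_consulted="pattern instruction confirmed by the user",  # placeholder
    elements=list(BREACH_OF_CONTRACT),
)

# Hypothetical jurisdiction-specific change: conditions are charted separately.
record.add(3, "Conditions required for defendant's performance occurred")
```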

If a count isn't in this library, map it directly from the jury instruction, statute, or complaint allegations. This library is not exhaustive; it covers the recurring counts.

---

## Contract

### Breach of contract

**Elements (baseline — Restatement (Second) of Contracts; CACI 303):**
1. Existence of a contract
2. Plaintiff's performance or excuse for nonperformance
3. Defendant's breach
4. Causation (the breach caused harm)
5. Damages

*Jurisdiction caveat: Some jurisdictions separate contract formation into sub-elements (offer, acceptance, consideration, mutual assent) and require them to be pleaded separately. Statute of frauds may add a writing requirement for certain contract types — not an element of the prima facie case but a defense.*

### Breach of the implied covenant of good faith and fair dealing

**Elements (baseline — Restatement (Second) of Contracts § 205; CACI 325):**
1. Existence of a contract
2. Plaintiff did all or substantially all of the things the contract required
3. All conditions required for defendant's performance occurred
4. Defendant unfairly interfered with plaintiff's right to receive the benefits of the contract
5. Plaintiff was harmed by defendant's conduct

*Jurisdiction caveat: Recognized in most states but not an independent tort in New York (limited to insurance context); in California requires a contract and is a separate cause of action distinct from breach of contract itself.*

### Promissory estoppel

**Elements (baseline — Restatement (Second) of Contracts § 90):**
1. A clear and unambiguous promise
2. Reasonable and foreseeable reliance by the promisee
3. Actual reliance to the promisee's detriment
4. Injustice avoidable only by enforcement of the promise

### Unjust enrichment / quantum meruit

**Elements (baseline — Restatement (Third) of Restitution and Unjust Enrichment):**
1. A benefit conferred upon the defendant by the plaintiff
2. Defendant's knowledge of the benefit (some jurisdictions)
3. Defendant's acceptance and retention of the benefit under circumstances making it inequitable to retain without payment

*Jurisdiction caveat: The elements and availability vary significantly — some jurisdictions require the absence of an adequate legal remedy; some do not recognize unjust enrichment as a standalone claim when a valid contract governs the same subject matter.*

---

## Tort — negligence and related

### Negligence

**Elements (baseline — Restatement (Second) of Torts §§ 281, 328A; CACI 400):**
1. Duty of care
2. Breach of duty
3. Actual cause (cause in fact)
4. Proximate cause (legal cause)
5. Damages

*Jurisdiction caveat: Contributory vs. comparative negligence regimes affect how the chart works as a defense. Some jurisdictions require physical injury for recovery of emotional distress damages.*

### Negligence per se

**Elements (baseline):**
1. Defendant violated a statute, ordinance, or regulation
2. The violation proximately caused the plaintiff's injury
3. The plaintiff is in the class of persons the statute was designed to protect
4. The harm is of the type the statute was designed to prevent

### Gross negligence / recklessness

**Elements (baseline):**
1. Duty of care
2. An extreme departure from the standard of care
3. Actual and proximate cause
4. Damages

*Jurisdiction caveat: Often relevant to defeat contractual limitations of liability and to support punitive damages. Definitions vary meaningfully by jurisdiction.*

---

## Tort — intentional

### Fraud / intentional misrepresentation

**Elements (baseline — Restatement (Second) of Torts § 525; CACI 1900):**
1. Misrepresentation of material fact (or actionable omission)
2. Knowledge of falsity (scienter)
3. Intent to induce reliance
4. Justifiable (or reasonable) reliance
5. Damages proximately caused by the reliance

*Jurisdiction caveat: Must be pleaded with particularity under Fed. R. Civ. P. 9(b) and most state equivalents. Some jurisdictions distinguish affirmative misrepresentation from omission (actionable only with a duty to disclose).*

### Negligent misrepresentation

**Elements (baseline — Restatement (Second) of Torts § 552):**
1. Misrepresentation of material fact
2. No reasonable grounds for believing it to be true
3. Intent to induce reliance (or made in the course of business for guidance of others)
4. Justifiable reliance
5. Damages proximately caused

*Jurisdiction caveat: Some jurisdictions require a fiduciary or special relationship; others do not. Economic loss rule may bar recovery where loss is purely economic.*

### Fraudulent concealment

**Elements (baseline):**
1. Concealment or suppression of a material fact
2. Defendant had a duty to disclose
3. Intent to defraud (concealing with purpose of inducing reliance)
4. Plaintiff was unaware and would not have acted as it did with knowledge
5. Damages

### Tortious interference with contract

**Elements (baseline — Restatement (Second) of Torts § 766; CACI 2201):**
1. Existence of a valid contract between plaintiff and a third party
2. Defendant's knowledge of the contract
3. Defendant's intentional acts designed to induce breach or disruption
4. Actual breach or disruption
5. Damages

### Tortious interference with prospective economic advantage

**Elements (baseline — Restatement (Second) of Torts § 766B):**
1. Existence of an economic relationship with probability of future economic benefit
2. Defendant's knowledge of the relationship
3. Intentional, wrongful (independently tortious or unlawful) acts designed to disrupt
4. Actual disruption
5. Damages

*Jurisdiction caveat: California and several other states require that the interfering conduct be "independently wrongful" — a separate wrongful act beyond the interference itself.*

### Defamation (libel / slander)

**Elements (baseline — Restatement (Second) of Torts § 558; CACI 1700 series):**
1. False statement of fact (not opinion)
2. Publication to a third party
3. Fault — negligence (private plaintiff, matter of public concern) or actual malice (public figure / public official — *New York Times Co. v. Sullivan*, 376 U.S. 254 (1964))
4. Damages (per se categories may obviate special damages)

*Jurisdiction caveat: Per se / per quod distinctions vary. Some states require retraction demand as a precondition. Anti-SLAPP statutes in many states change the burden at an early stage.*

### Conversion

**Elements (baseline — Restatement (Second) of Torts § 222A):**
1. Plaintiff's ownership or right to possession of the property at the time of conversion
2. Defendant's wrongful act (exercise of dominion inconsistent with plaintiff's rights)
3. Damages

### Trespass to chattels

**Elements (baseline — Restatement (Second) of Torts §§ 217, 218):**
1. Plaintiff's possessory interest in the chattel
2. Defendant's intentional interference with plaintiff's use or possession
3. Actual damage (dispossession, impairment of condition, deprivation of use)

### Intentional infliction of emotional distress

**Elements (baseline — Restatement (Second) of Torts § 46):**
1. Extreme and outrageous conduct
2. Intent to cause, or reckless disregard of the probability of causing, severe emotional distress
3. Severe emotional distress
4. Actual and proximate causation

---

## Fiduciary / corporate

### Breach of fiduciary duty

**Elements (baseline):**
1. Existence of a fiduciary relationship
2. Breach of a fiduciary duty (duty of care, duty of loyalty, or duty of good faith)
3. Causation
4. Damages (or, in equity, unjust enrichment / disgorgement)

*Jurisdiction caveat: Delaware's framework distinguishes the duty of care from the duty of loyalty (which includes good faith) and applies the business judgment rule as a presumption. Entire fairness review applies in conflict transactions. Demand futility / derivative standing rules add significant procedural elements for derivative claims.*

### Aiding and abetting breach of fiduciary duty

**Elements (baseline):**
1. Existence of a fiduciary duty
2. Breach of that duty by the fiduciary
3. Knowing participation in the breach by the defendant
4. Damages proximately caused

---

## Securities

### § 10(b) / Rule 10b-5 securities fraud

**Elements (baseline — *Dura Pharmaceuticals, Inc. v. Broudo*, 544 U.S. 336 (2005); *Stoneridge Inv. Partners v. Scientific-Atlanta*, 552 U.S. 148 (2008)):**
1. Material misrepresentation or omission (omission actionable when there is a duty to disclose)
2. Scienter (intent to deceive, manipulate, or defraud — or at minimum recklessness)
3. Connection with the purchase or sale of a security
4. Reliance (presumed under fraud-on-the-market per *Basic Inc. v. Levinson*, 485 U.S. 224 (1988))
5. Economic loss
6. Loss causation (the misrepresentation caused the loss)

*Jurisdiction caveat: PSLRA heightened pleading standards apply in federal court: scienter must be pleaded with particularity giving rise to a strong inference. Class certification requires additional Halliburton / Amgen analysis.*

### Securities Act § 11

**Elements (baseline):**
1. Acquisition of a security issued pursuant to a registration statement
2. Material misrepresentation or omission in the registration statement
3. Tracing (plaintiff's shares traceable to the allegedly defective registration statement)

*Jurisdiction caveat: Strict liability on the issuer; non-issuer defendants such as underwriters and directors have a due diligence defense. Damages are defined by § 11(e), 15 U.S.C. § 77k(e).*
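
Because the damages measure is statutory, it can be checked arithmetically. A minimal per-share sketch of the three alternatives in § 11(e) follows; the function name and prices are hypothetical, and the sketch ignores the negative-causation defense and the statutory caps on underwriter liability.

```python
from decimal import Decimal
from typing import Optional


def section_11_loss_per_share(
    paid: Decimal,
    offering_price: Decimal,
    value_at_suit: Decimal,
    sold_before_suit: Optional[Decimal] = None,
    sold_after_suit: Optional[Decimal] = None,
) -> Decimal:
    """Hypothetical helper: per-share measure before any causation offset."""
    # The amount paid counts only up to the public offering price.
    base = min(paid, offering_price)
    if sold_before_suit is not None:
        loss = base - sold_before_suit
    elif sold_after_suit is not None:
        # A post-suit sale price applies only if it yields the smaller loss.
        loss = min(base - value_at_suit, base - sold_after_suit)
    else:
        loss = base - value_at_suit
    return max(loss, Decimal(0))


# Illustrative prices: bought at 22 in the aftermarket, offered at 20, worth 12 at suit.
held = section_11_loss_per_share(Decimal(22), Decimal(20), Decimal(12))  # 8
sold_later = section_11_loss_per_share(
    Decimal(22), Decimal(20), Decimal(12), sold_after_suit=Decimal(14)
)  # 6
```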

---

## Antitrust

### Sherman Act § 1 (agreement in restraint of trade)

**Elements (baseline):**
1. Existence of a contract, combination, or conspiracy (concerted action between two or more independent economic actors)
2. Unreasonable restraint of trade (per se illegal categories or rule-of-reason analysis)
3. Effect on interstate commerce
4. Antitrust injury
5. Damages

### Sherman Act § 2 (monopolization)

**Elements (baseline):**
1. Possession of monopoly power in the relevant market
2. Willful acquisition or maintenance of that power (as distinct from growth or development as a consequence of a superior product, business acumen, or historic accident)
3. Antitrust injury
4. Damages

---

## Employment

### Title VII disparate treatment (McDonnell Douglas burden-shifting)

**Prima facie elements (baseline — *McDonnell Douglas Corp. v. Green*, 411 U.S. 792 (1973)):**
1. Membership in a protected class
2. Qualification for the position
3. Adverse employment action
4. Circumstances giving rise to an inference of discrimination (often: similarly situated employees outside the protected class treated more favorably, or the position filled by someone outside the class)

*Then: the burden of production shifts to the defendant to articulate a legitimate nondiscriminatory reason, then back to the plaintiff to show pretext. The burden of persuasion stays with the plaintiff throughout. The chart should separate prima facie evidence from pretext evidence.*
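
One way to keep the stages separate is to tag each cite with its stage and walk the stages in order, stopping at the first one with an uncited point. This is a minimal sketch: the stage labels, point labels, and exhibit names are hypothetical, and it checks only whether a cite exists, not whether the evidence is sufficient.

```python
from collections import defaultdict

# Hypothetical labels: (stage, party who must come forward, points needing a cite).
STAGES = (
    ("prima facie", "plaintiff",
     ("protected class", "qualified", "adverse action", "inference")),
    ("stated reason", "defendant", ("legitimate reason",)),
    ("pretext", "plaintiff", ("pretext",)),
)


def first_open_stage(evidence):
    """Return (stage, party, uncited points) for the earliest gap, else None."""
    cited = defaultdict(set)
    for stage, point, _cite in evidence:
        cited[stage].add(point)
    for stage, party, points in STAGES:
        missing = [p for p in points if p not in cited[stage]]
        if missing:
            return stage, party, missing
    return None


# Placeholder exhibits for illustration only.
evidence = [
    ("prima facie", "protected class", "Ex. A"),
    ("prima facie", "qualified", "Ex. B"),
    ("prima facie", "adverse action", "Ex. C"),
    ("prima facie", "inference", "Ex. D"),
    ("stated reason", "legitimate reason", "Ex. E"),
]

gap = first_open_stage(evidence)  # ('pretext', 'plaintiff', ['pretext'])
```

The same exhibit (comparator data, for instance) can support both the inference and pretext; in this layout it gets one row per stage.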

### Title VII hostile work environment

**Elements (baseline — *Harris v. Forklift Systems, Inc.*, 510 U.S. 17 (1993)):**
1. Membership in a protected class
2. Unwelcome harassment
3. Harassment based on a protected characteristic
4. Harassment sufficiently severe or pervasive to alter the conditions of employment and create an abusive working environment
5. Employer liability (depending on who the harasser was — supervisor under *Faragher/Ellerth*; coworker under *Vance v. Ball State University*, 570 U.S. 421 (2013))

### Title VII retaliation

**Prima facie elements (baseline — *Burlington N. & S. F. R. Co. v. White*, 548 U.S. 53 (2006); *University of Texas Southwestern Med. Ctr. v. Nassar*, 570 U.S. 338 (2013)):**
1. Protected activity (opposing discrimination or participating in a proceeding)
2. Materially adverse action (one that would dissuade a reasonable employee from engaging in protected activity)
3. But-for causal connection between the protected activity and the adverse action

### ADEA disparate treatment

**Elements (baseline — *Gross v. FBL Fin. Servs., Inc.*, 557 U.S. 167 (2009)):**
1. Plaintiff is 40 or older
2. Qualified for the position
3. Adverse employment action
4. But-for causation — age was the but-for cause of the adverse action (not merely a motivating factor)

### FLSA overtime claim

**Elements (baseline):**
1. Employer-employee relationship covered by the FLSA (enterprise or individual coverage)
2. Employee worked more than 40 hours in a workweek
3. Employer failed to pay one and one-half times the regular rate for overtime hours
4. The employee is non-exempt (exemptions are affirmative defenses, so the employer bears the burden on this point)
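
Elements 2 and 3 reduce to arithmetic done one workweek at a time; hours are not averaged across weeks. A minimal sketch, assuming the regular rate has already been determined and the employee is non-exempt; the function name and figures are hypothetical, and liquidated damages and state-law rules are left out.

```python
from decimal import Decimal

OVERTIME_THRESHOLD = Decimal(40)  # hours per workweek
OVERTIME_MULTIPLIER = Decimal("1.5")


def overtime_shortfall(
    hours: Decimal, regular_rate: Decimal, paid_for_overtime_hours: Decimal
) -> Decimal:
    """Hypothetical helper: unpaid overtime for a single workweek."""
    overtime_hours = max(hours - OVERTIME_THRESHOLD, Decimal(0))
    owed = overtime_hours * regular_rate * OVERTIME_MULTIPLIER
    return max(owed - paid_for_overtime_hours, Decimal(0))


# Illustrative weeks at a regular rate of 20: (hours, pay for hours over 40).
weeks = [
    (Decimal(50), Decimal(200)),  # 10 overtime hours paid at straight time only
    (Decimal(30), Decimal(0)),    # a short week does not offset the long one
]

total = sum(overtime_shortfall(h, Decimal(20), paid) for h, paid in weeks)  # 100
```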

### Wrongful termination in violation of public policy

**Elements (baseline — varies by state; California *Tameny* formulation representative):**
1. Employer-employee relationship
2. Termination (or constructive discharge)
3. Violation of a fundamental public policy tethered to a statute or constitutional provision
4. Damages

---

## Trade secret / IP (civil)

### Trade secret misappropriation (DTSA / UTSA)

**Elements (baseline — 18 U.S.C. § 1836; UTSA § 1):**
1. The information qualifies as a trade secret (it derives independent economic value from not being generally known or readily ascertainable by proper means)
2. The owner took reasonable measures to maintain secrecy
3. Misappropriation — acquisition by improper means, or disclosure / use in breach of a duty to maintain secrecy

*Jurisdiction caveat: DTSA requires interstate nexus. UTSA adopted in most states but not New York (which follows common-law Restatement of Torts § 757 approach) or Massachusetts (MUTSA). Preemption of related common-law tort claims varies.*

### Copyright infringement

**Elements (baseline — 17 U.S.C. § 501):**
1. Ownership of a valid copyright
2. Copying of constituent elements of the work that are original

*Jurisdiction caveat: Registration (or preregistration) required before filing infringement suit — *Fourth Estate Public Benefit Corp. v. Wall-Street.com, LLC*, 586 U.S. 296 (2019). Substantial similarity analysis varies by circuit.*

### Trademark infringement (Lanham Act § 32 / § 43(a))

**Elements (baseline — 15 U.S.C. §§ 1114, 1125(a)):**
1. Plaintiff owns a valid, protectable mark (registration aids; not required for § 43(a))
2. Defendant's use in commerce of a similar mark
3. Likelihood of confusion among relevant consumers

*Jurisdiction caveat: Multi-factor likelihood-of-confusion test varies by circuit (Sleekcraft, Polaroid, du Pont, etc.). For patent infringement, route to the patent mode of this skill.*

---

## Property

### Trespass to land

**Elements (baseline — Restatement (Second) of Torts § 158):**
1. Plaintiff's possession of the land
2. Defendant's intentional entry (or causing entry of a thing)
3. Without consent or privilege

### Nuisance (private)

**Elements (baseline — Restatement (Second) of Torts § 821D):**
1. Plaintiff's interest in the use and enjoyment of land
2. Substantial and unreasonable interference with that use and enjoyment
3. Caused by the defendant's conduct (intentional or negligent)
4. Damages

---

## Affirmative defenses (selected)

Defenses have their own elements that the party raising the defense generally must prove. Map them the same way as causes of action — elements, evidence, gap list.

### Statute of limitations

**Elements (baseline):**
1. The applicable limitations period for the claim
2. The claim accrued on a specific date (with any discovery-rule or tolling analysis)
3. The complaint was filed after the period ran
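
The three elements amount to a date comparison. A minimal sketch, assuming a period stated in whole years, tolling expressed as a day count, and a weekend deadline that rolls to Monday; the helper names, dates, and two-year period are hypothetical, court holidays are ignored, and the jurisdiction's own time-computation rule controls.

```python
from datetime import date, timedelta


def add_years(start: date, years: int) -> date:
    """Return the anniversary date; assumes Feb. 29 maps to Feb. 28."""
    try:
        return start.replace(year=start.year + years)
    except ValueError:
        return start.replace(year=start.year + years, day=28)


def last_day_to_file(accrual: date, years: int, tolled_days: int = 0) -> date:
    """Hypothetical helper: deadline after tolling and weekend rollover."""
    deadline = add_years(accrual, years) + timedelta(days=tolled_days)
    while deadline.weekday() >= 5:  # 5 is Saturday, 6 is Sunday
        deadline += timedelta(days=1)
    return deadline


# Illustrative dates and an assumed two-year period.
accrual, filed = date(2021, 3, 15), date(2023, 4, 3)
late_without_tolling = filed > last_day_to_file(accrual, 2)                # True
late_with_tolling = filed > last_day_to_file(accrual, 2, tolled_days=30)   # False
```

Running the comparison with and without tolling shows whether the defense turns on element 2.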

### Laches (equitable defense)

**Elements (baseline):**
1. Unreasonable delay by the plaintiff in asserting the claim
2. Prejudice to the defendant caused by the delay

### Equitable estoppel

**Elements (baseline):**
1. Defendant's conduct or representation
2. Plaintiff's reliance on it
3. Detrimental change in plaintiff's position
4. Injustice if estoppel is not applied

### Waiver

**Elements (baseline):**
1. Existence of a known right
2. Voluntary relinquishment of that right (intentional and with knowledge)

### Unclean hands (equitable defense)

**Elements (baseline):**
1. Inequitable or wrongful conduct by the plaintiff
2. Conduct directly related to the subject of the claim
3. Prejudice to the defendant

### Release

**Elements (baseline):**
1. A valid release agreement
2. Covering the claims at issue
3. Supported by consideration (generally)
4. Executed by a party with authority

### Accord and satisfaction

**Elements (baseline — UCC § 3-311 for negotiable instruments; common law otherwise):**
1. A bona fide dispute over an unliquidated or disputed claim
2. Agreement to settle the dispute
3. Tender of performance in full satisfaction
4. Acceptance of the tender

### Failure to mitigate damages

**Elements (baseline):**
1. The plaintiff could have reduced damages by reasonable effort
2. The plaintiff failed to make that effort
3. The amount by which damages could have been reduced
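
Element 3 is the number that drives the reduction. A minimal sketch, assuming the avoidable loss is measured net of what the reasonable effort would have cost (confirm in the jurisdiction); the symbols and figures are hypothetical: $D$ is proven damages, $A$ the loss reasonable effort would have avoided, and $C$ the cost of that effort.

$$
D_{\text{recoverable}} = D - \max(A - C,\ 0)
$$

With $D = 100{,}000$, $A = 30{,}000$, and $C = 2{,}000$, the reduction is $28{,}000$ and the recoverable amount is $72{,}000$.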

### Comparative fault / contributory negligence

**Elements (baseline — jurisdiction-dependent):**
1. Plaintiff's own negligent conduct
2. Proximate cause of plaintiff's own injury
3. (Comparative regimes) apportionment of fault

*Jurisdiction caveat: The jurisdiction's regime determines the effect: pure comparative (recovery reduced by plaintiff's share of fault), modified comparative (reduced, and barred at a 50% or 51% threshold), or pure contributory (generally a complete bar; Alabama, Maryland, North Carolina, Virginia, D.C.).*
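
The regimes diverge most at the thresholds, which a short calculation makes visible. A minimal sketch, assuming whole-number fault percentages and a single defendant; the regime labels, function name, and figures are hypothetical, and exceptions such as last clear chance are ignored.

```python
from decimal import Decimal


def recovery(damages: Decimal, plaintiff_fault_pct: int, regime: str) -> Decimal:
    """Hypothetical helper: award after applying the plaintiff's share of fault."""
    if not 0 <= plaintiff_fault_pct <= 100:
        raise ValueError("fault percentage must be between 0 and 100")
    barred = {
        "pure_comparative": False,
        "modified_50": plaintiff_fault_pct >= 50,  # barred at 50% or more
        "modified_51": plaintiff_fault_pct >= 51,  # barred at 51% or more
        "contributory": plaintiff_fault_pct > 0,   # any fault bars recovery
    }[regime]
    if barred:
        return Decimal(0)
    return damages * (100 - plaintiff_fault_pct) / 100


# Illustrative verdict: damages of 100,000 with fault split evenly.
REGIMES = ("pure_comparative", "modified_50", "modified_51", "contributory")
even_split = {r: recovery(Decimal(100_000), 50, r) for r in REGIMES}
```

On an even split, the plaintiff recovers 50,000 under pure comparative and the 51% bar, and nothing under the 50% bar or contributory negligence.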

### Assumption of risk

**Elements (baseline):**
1. Plaintiff's actual knowledge of the risk
2. Plaintiff's voluntary acceptance of the risk
3. The injury resulted from that risk

### Failure to exhaust administrative remedies

**Elements (baseline):**
1. Statute or regulation requires administrative exhaustion
2. Plaintiff did not complete the required administrative process
3. No recognized exception (futility, irreparable harm, etc.) applies

---

## Adding a template

This library is not exhaustive. When a new cause of action or defense comes up:
1. Map the elements from the controlling pattern instruction, statute, or Restatement.
2. If the template is likely to recur across matters, add it here with a citation.
3. Note the jurisdiction caveat — where the elements vary, say so and give one representative alternative formulation.

Templates are a baseline, not an authority. The jurisdiction's pattern instruction or statute always controls.
