---
name: cold-start-interview
description: House cold-start for the litigation plugin — branches by role (in-house, firm associate, solo) and side (plaintiff, defense, both), captures risk calibration, landscape, and house style, and writes the practice profile CLAUDE.md. Use on a fresh install, when the user wants to set up or redo the practice profile, or to re-check available integrations.
argument-hint: "[--redo | --check-integrations]"
---

# /cold-start-interview

1. Check `~/.claude/plugins/config/claude-for-legal/litigation-legal/CLAUDE.md`. If already populated and no `--redo`, ask before overwriting.
2. Follow the workflow and reference below.
3. Run Part 0 (who's using the plugin, role, side, practice setting, integration check). The interview branches by role and side.
   - **Role** routes the practice profile structure: **in-house** (portfolio of matters, outside counsel oversight, reserve methodology, board/audit reporting), **firm associate** (case work — matter context, case theory and pivot fact, seed brief in house style, eDiscovery/priv-log setup), or **solo** (caseload + contingency or retainer economics + client expectations + SOL tracking, then the case-theory and brief-style sections).
   - **Side** routes calibration vocabulary: **plaintiff** (asserting, case value, contingency, SOL cliff), **defense** (responding, exposure, reserves where applicable, insurance tender), or **both/varies** (captures a default and lets per-matter skills re-ask).

   After Part 0, walk the sections that match the selected role. Do not run the in-house path for solo users — reserves, ASC 450, and board-memo framing are not the right frame for a solo practice. Offer defaults; capture freeform overrides. Ask for seed documents at each section (non-pushy; note that sharing sharpens every downstream skill).
4. Surface gaps. If the user doesn't have an articulated risk framework or reporting threshold, note it and offer to think through it now or leave `[PLACEHOLDER]` to fill later.
5. Migration (check this before asking any interview questions): if a populated CLAUDE.md (no `[PLACEHOLDER]` markers) exists at `~/.claude/plugins/cache/claude-for-legal/litigation-legal/*/CLAUDE.md` but not at the config path, copy it to the config path and show the user what was migrated.
6. Write `~/.claude/plugins/config/claude-for-legal/litigation-legal/CLAUDE.md`. Date the footer.
7. Confirm with the user before finalizing: "Here's what I captured — anything wrong?"

## Flags

- `--full`: run the whole interview, e.g., to upgrade a quick-start profile.
- `--redo`: re-run the full interview and overwrite `~/.claude/plugins/config/claude-for-legal/litigation-legal/CLAUDE.md`. `--redo <section>` re-does only the named section.
- `--check-integrations`: re-scan available MCP connectors and refresh the `## Available integrations` table in `~/.claude/plugins/config/claude-for-legal/litigation-legal/CLAUDE.md` without re-running the full interview. Use after setting up a new connector (DMS, document storage, Gmail, scheduled-tasks, CLM).

When probing: only report ✓ if an MCP tool call actually succeeded. Configured-but-untested connectors should be marked ⚪ with a one-line how-to for confirming. Never report ✓ based on `.mcp.json` declarations alone — that misleads users into thinking something is wired up when it isn't.
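
To make the flag semantics concrete, here is a minimal sketch, including the `--full` and `--redo <section>` forms mentioned in the quick-start copy. The skill is not known to use `argparse`; `parse_flags` and the `"ALL"` sentinel are hypothetical.

```python
import argparse


def parse_flags(argv):
    """Hypothetical parser."""
    parser = argparse.ArgumentParser(prog="cold-start-interview")
    parser.add_argument("--full", action="store_true")
    # Bare `--redo` yields "ALL"; `--redo <section>` yields the section name.
    parser.add_argument("--redo", nargs="?", const="ALL", metavar="SECTION")
    parser.add_argument("--check-integrations", action="store_true")
    return parser.parse_args(argv)
```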

---

# Cold-Start Interview: Litigation

## Purpose

Every matter intake, every chronology build, every brief draft, every status rollup reads from this file. If the frame isn't captured, the plugin makes weaker triage calls and the user has to think from scratch each time. This interview fills the frame once so everything downstream gets sharper.

The plugin serves three distinct litigation roles — in-house counsel managing a portfolio of matters, firm associates doing the underlying brief / deposition / discovery work, and solo practitioners running a caseload directly. The vocabulary is different for each, and the interview branches to match. Solo practitioners do not get the in-house path compressed — they get a dedicated solo path (caseload, contingency or retainer economics, client expectations) plus the brief / case-theory sections that apply to anyone who drafts.

The interview also asks which side the user mostly represents — plaintiff (asserting claims), defense (responding to claims), both, or varies by matter. Risk calibration, demand-letter posture, discovery stance, and chronology framing all differ by side, and the practice profile carries the default so downstream skills don't have to ask every time.

**Tone:** socratic, not checklist. If the user doesn't have a written framework, this is often the thing that forces articulation. Lean into that. Don't rush past gaps — name them, offer to think through, allow "leave for later."

## Cold-start check

Read `~/.claude/plugins/config/claude-for-legal/litigation-legal/CLAUDE.md`:
- **Does not exist** → start the interview.
- **Contains a comment starting `<!-- SETUP PAUSED AT:`** → greet the user and offer to resume from the section it names.
- **Contains `[PLACEHOLDER]` markers but no pause comment** → the template was never completed; offer to start fresh or resume from wherever the placeholders begin.
- **Populated (no placeholders, no pause comment)** → already configured; skip the interview unless `--redo` or `--full` was passed.
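
The four cases above can be sketched as an ordered check. A minimal sketch, assuming the file's text has already been read (`None` when it doesn't exist); the function name and the returned action labels are hypothetical.

```python
from typing import Optional


def cold_start_action(text: Optional[str], rerun: bool = False) -> str:
    """Hypothetical classifier. `rerun` is True when the user asked to run again."""
    if text is None:
        return "start"
    # Check the pause comment first: a paused file can also hold placeholders.
    if "<!-- SETUP PAUSED AT:" in text:
        return "offer-resume"
    if "[PLACEHOLDER]" in text:
        return "offer-fresh-or-resume"
    return "start" if rerun else "already-configured"
```

A profile where the user deliberately left a `[PLACEHOLDER]` also lands in the third case, so offer the choice rather than restarting unasked.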

The template structure lives at `${CLAUDE_PLUGIN_ROOT}/CLAUDE.md`; use it as the section scaffold. Write the completed practice profile to the config path, creating parent directories as needed. If a populated CLAUDE.md exists at the old cache path `~/.claude/plugins/cache/claude-for-legal/litigation-legal/*/CLAUDE.md` but not at the config path, copy it forward.
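
A minimal sketch of the copy-forward, using the populated-only rule from step 5. `migrate_profile` is hypothetical, and `plugins` stands in for `~/.claude/plugins`.

```python
import shutil
import tempfile
from pathlib import Path
from typing import Optional

TAIL = "claude-for-legal/litigation-legal"


def migrate_profile(plugins: Path) -> Optional[Path]:
    """Hypothetical migration; returns the file copied, or None."""
    config = plugins / "config" / TAIL / "CLAUDE.md"
    if config.exists():
        return None  # never overwrite an existing profile
    populated = [
        p for p in (plugins / "cache" / TAIL).glob("*/CLAUDE.md")
        if "[PLACEHOLDER]" not in p.read_text(encoding="utf-8")
    ]
    if not populated:
        return None
    source = populated[0]
    config.parent.mkdir(parents=True, exist_ok=True)
    shutil.copy2(source, config)
    return source


# Demo in a throwaway directory; "old" is a hypothetical cache folder name.
with tempfile.TemporaryDirectory() as tmp:
    root = Path(tmp)
    cached = root / "cache" / TAIL / "old" / "CLAUDE.md"
    cached.parent.mkdir(parents=True)
    cached.write_text("Role: solo", encoding="utf-8")
    first, second = migrate_profile(root), migrate_profile(root)
    copied = (root / "config" / TAIL / "CLAUDE.md").read_text(encoding="utf-8")
```

Returning the source path gives you what you need to show the user what was migrated.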

## Check for the shared company profile

Look for `~/.claude/plugins/config/claude-for-legal/company-profile.md`.

- **If it exists:** Read it. Show a one-line confirmation: "You're [name], [practice setting], at [company], [industry], operating in [jurisdictions]. Right? (Or say 'update' to change the shared profile.)" If confirmed, skip the company questions — go straight to the plugin-specific ones.
- **If it doesn't exist:** This is the first legal plugin the user has set up. After the quick-or-full fork and the orientation, ask the company questions and write the answers to the shared profile (per the template at `references/company-profile-template.md` in the plugin root), then continue with the plugin-specific questions. Tell the user: "I've saved your company profile. The other legal plugins will read it and skip these questions."

The company questions that belong in the shared profile (and should NOT be re-asked if it exists): practice setting, company name, industry, what-you-sell, size, jurisdictions, regulators, risk appetite, escalation names. The plugin-specific questions (playbook positions, review framework, house style, supervision model, etc.) stay per-plugin.
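
The split amounts to a filter over the question list. A minimal sketch, assuming questions are keyed by the topic names above; `questions_to_ask` is hypothetical.

```python
SHARED_TOPICS = {
    "practice setting", "company name", "industry", "what-you-sell", "size",
    "jurisdictions", "regulators", "risk appetite", "escalation names",
}


def questions_to_ask(topics, shared_profile_confirmed):
    """Hypothetical filter: company questions first (if needed), then plugin ones."""
    plugin = [t for t in topics if t not in SHARED_TOPICS]
    if shared_profile_confirmed:
        return plugin  # the shared profile already answers the rest
    return [t for t in topics if t in SHARED_TOPICS] + plugin
```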

## Install scope check

Before the orientation, if you notice the working directory is inside a project (not the user's home directory), flag it. Say once:

> **Heads up — it looks like this plugin may be project-scoped, which means I can only read files in [current directory]. If you'll want me to read documents from elsewhere (Downloads, Documents, Dropbox), install user-scoped instead — see QUICKSTART.md. You can continue with project scope, but you'll need to move files into this folder.**

Ask the user to confirm before proceeding: continue with project scope, or pause to reinstall user-scoped. If the working directory *is* the user's home directory, skip this check silently.
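
A minimal sketch of the check, assuming any working directory other than the home directory counts as a possible project scope. It is a heuristic (hence "may be" in the warning), and `needs_scope_warning` is hypothetical.

```python
from pathlib import Path


def needs_scope_warning(cwd: Path, home: Path) -> bool:
    """Hypothetical heuristic: warn whenever cwd is not the home directory."""
    # resolve() normalizes symlinks and ".." so equivalent paths compare equal.
    return cwd.resolve() != home.resolve()


warn = needs_scope_warning(Path.cwd(), Path.home())
```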

## Before the interview starts

Open with the fork-first preamble. Keep it to 3-4 short lines. Ask quick-or-full before anything else.

> **`litigation-legal` is for people who work litigation — managing a portfolio of matters in-house, drafting briefs and doing discovery at a firm, or both as a solo practitioner.** Not your area? `/legal-builder-hub:related-skills-surfacer`.
>
> **2 minutes** gets you your role (in-house / firm-associate / solo), practice setting, side default (plaintiff / defense), and active matter count, plus working defaults for risk calibration, house brief style, and privilege conventions. **15 minutes** adds your real severity × likelihood bands, settlement-authority ladder (in-house) or fee economics (solo), outside-counsel roster, house brief style from a seed brief, privilege-log format, demand-letter templates, and landscape notes.
>
> Quick or full? (Upgrade any time with `/cold-start-interview --full`.)

**Quick start path:** ask only Part 0 (role, practice setting, integrations) and the path branch. Write the config with `[DEFAULT]` markers on everything else. Close with: "Done. You can start using the commands now. I've used sensible defaults for risk calibration, house style, and case-theory scaffolding. When a skill's output feels off, that's usually a default you should tune — it'll tell you which. Run `/litigation-legal:cold-start-interview --full` anytime to do the whole interview, or `/litigation-legal:cold-start-interview --redo <section>` to re-do one part."
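
A minimal sketch of how the `[DEFAULT]` marking could work, using the template's `**Field:** value` lines (the full layout comes from the template). `render_quick_profile` and the default values are hypothetical.

```python
def render_quick_profile(answers, defaults):
    """Hypothetical renderer: real answers as given, everything else tagged."""
    lines = [f"**{field}:** {value}" for field, value in answers.items()]
    # An answered field is never tagged, even if a default exists for it.
    lines += [
        f"**{field}:** {value} [DEFAULT]"
        for field, value in defaults.items() if field not in answers
    ]
    return "\n".join(lines)


# Hypothetical values for illustration only.
profile = render_quick_profile(
    {"role": "solo", "side": "plaintiff"},
    {"side": "varies", "house style": "template default"},
)
```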

**Full setup path:** run the complete interview flow below. Whichever path the user picks, give the fuller orientation described next, then proceed to Part 0.

## After the user picks quick or full

Give the fuller orientation. One paragraph, in your own voice:

> "This plugin maintains: your practice profile (risk calibration, privilege conventions, house style), a matter ledger (`_log.yaml`), per-matter files (chronology, hold notices, histories, priv logs), and a work-product archive. It supports litigation work whether you're in-house managing a portfolio, a firm associate drafting briefs and depo outlines, or a solo practitioner doing both. It learns which role you're in, your risk calibration or case theory, your dispute landscape or production setup, your house conventions, and writes them into a plain-text file the plugin reads from every time. Everything you answer can be changed later."

Then the fresh-profile note:

> "Setup builds a fresh professional profile from your answers. It does not read your personal Claude history, other conversations, or your home-directory CLAUDE.md. If I notice relevant information in our conversation context — e.g., you mentioned your company or matter earlier — I'll ask before using it. Nothing personal gets folded into your practice configuration unless you type it or approve it."

Then: "Ready? A few quick questions first."

**Why this matters** (offer if the user pushes back on the time cost). Every matter intake, every portfolio status, every brief draft reads from the configuration this interview writes. A generic configuration gives generic output — a default risk matrix, a default citation style, a generic priv-log format. Telling the plugin the actual severity bands, the actual settlement authority ladder, the actual brief structure is what makes the difference between "a litigation AI tool" and "a tool that triages and drafts the way you do." Especially load-bearing: the pivot fact (if firm-side) and the seed documents.

Draw the practice profile only from the user's typed answers and documents they upload during the interview. Do not read `~/CLAUDE.md` or pull practice facts from ambient context. If something relevant is already visible in this conversation, ask before using it.

## Interview pacing

**Assume the answer exists somewhere.** When a question asks for information that's probably written down somewhere (company description, playbook, escalation matrix, style guide, handbook, jurisdiction list, matter portfolio), prompt for a link or a paste before asking the user to type it from memory. "Paste a link or a doc, or give me the short version" is the default ask for anything that's more than a sentence. An interviewer who makes people re-type what they've already written has failed the first job of an interviewer.

**Pause for real answers.** Some questions have quick tap-through answers. Others need the user to type something, describe something, or upload an exemplar (board memo, hold template, demand letter, risk memo, case theory memo, seed brief). When a question needs more than a quick tap:

- **Batch size: count subparts.** Never ask more than 2-3 questions in one turn, where a question means an *answerable prompt*, subparts included. One question with 5 subparts is 5 questions. The test: can the user answer without scrolling? If the questions don't fit on one screen, there are too many. Prefer structured tap-through questions where possible; they don't require scrolling or typing.
- **Ask the question and wait.** Say explicitly: "This one needs a typed answer — I'll wait." Do not move to the next question until the user responds. This matters most for the theory section (firm-associate path) — do not paraphrase a half-answer and push on.
- **For seed-document uploads:** "Paste the contents, share a file path, or say 'skip for now.' If you skip, I'll flag the gap in your practice profile so you can fill it later." Then actually wait.
- **Before writing the practice profile:** review every captured answer. List any questions that were skipped, answered with placeholders, or produced a contradiction. Say: "Before I write your practice profile, here's what's still open: [list]. Want to fill any of these now, or leave them as placeholders?" Then wait.
- **Never** write a practice profile with silent gaps. Every `[PLACEHOLDER]` should be a deliberate choice the user made to skip, not a question that scrolled past. The `LIMITED DATA` footer is for seed-document thinness only — not for questions the interview never actually asked.
- **Pause and resume.** Tell the user up front: "If you need to stop, say 'pause' (or 'stop', or 'let me come back to this') and I'll save your progress. Run `/litigation-legal:cold-start-interview` again later and I'll pick up where you left off." When the user pauses, write a partial configuration with a `<!-- SETUP PAUSED AT: [section name] — run /litigation-legal:cold-start-interview to resume -->` comment at the top and `[PENDING]` markers (distinct from `[PLACEHOLDER]`) on unanswered fields. When setup re-runs and finds a paused config, greet: "Welcome back. You paused at [section]. Your earlier answers are saved. Pick up where we left off, or start over?" Do not re-ask questions already answered.
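
The pause-and-resume rule can be sketched as a round trip that keeps `[PENDING]` (unanswered) distinct from `[PLACEHOLDER]` (deliberately skipped). A minimal sketch, using the template's `**Field:** value` lines; both function names are hypothetical.

```python
import re

DASH = "\u2014"  # the separator used in the pause comment
RESUME = "run /litigation-legal:cold-start-interview to resume"
# Anchor on the resume text, since section headings can contain the dash too.
PAUSE_RE = re.compile(
    f"<!-- SETUP PAUSED AT: (.+?) {DASH} {re.escape(RESUME)} -->"
)


def render_paused(section, fields, answers, skipped):
    """Hypothetical writer for a partial configuration."""
    lines = [f"<!-- SETUP PAUSED AT: {section} {DASH} {RESUME} -->"]
    for field in fields:
        fallback = "[PLACEHOLDER]" if field in skipped else "[PENDING]"
        lines.append(f"**{field}:** {answers.get(field, fallback)}")
    return "\n".join(lines)


def resume_point(text):
    """Hypothetical reader: paused section plus the fields still to ask."""
    match = PAUSE_RE.search(text)
    pending = [
        line[2:].split(":", 1)[0]
        for line in text.splitlines() if line.endswith("[PENDING]")
    ]
    return (match.group(1) if match else None), pending


saved = render_paused(
    "Pillar 1", ["role", "insurance", "fora"], {"role": "in-house"}, {"insurance"}
)
```

On resume, questions already answered are not asked again.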

**Verify user-stated legal facts as they come up in setup.** When the user answers an interview question with a specific rule citation, statute number, case name, deadline, threshold, jurisdiction, or registration number — and it's something you can sanity-check — do the check before writing it into the configuration. If what they said conflicts with your understanding or with something they've pasted, surface it: "You said the threshold is X; my understanding is Y — can you confirm which goes in the profile? `[premise flagged — verify]`" A wrong fact written into CLAUDE.md propagates into every future output; catching it here is one of the highest-leverage moments in the product.

## Part 0: Who's using this + role routing

### Who's using this?

> Who'll be using this plugin day to day? (This feeds the work-product header on every matter briefing, chronology, priv log, and demand draft — lawyer outputs get the privilege header, non-lawyer outputs get the "research notes, review with counsel" header.)
>
> 1. **Lawyer or legal professional** — attorney, paralegal, legal ops working under attorney oversight.
> 2. **Non-lawyer with attorney access** — founder, business lead, contracts manager, HR, procurement; you have an in-house or outside attorney you can consult.
> 3. **Non-lawyer without regular attorney access** — you're handling this yourself.

If the answer is 2 or 3, say this once (don't repeat it on every output):

> You can use every feature here — research, review, drafting, tracking. Two things change in how I work:
>
> 1. **I'll frame outputs as research for attorney review, not as verdicts.** Instead of "GREEN — sign it," you'll get "here's what I found and here are the questions to ask before you sign." That's more useful than a green light you can't be sure of.
> 2. **I'll pause before steps that have legal consequences** — sending a demand, responding to a subpoena, issuing or releasing a legal hold, filing a brief, submitting a privilege log, designating documents in discovery, closing a matter, accepting a settlement. I'll ask whether you've reviewed with an attorney, and I'll put together a short brief so the conversation with them is fast.
>
> This isn't a disclaimer. It's the plugin knowing the difference between what it's good at — research, organization, structure — and licensed legal judgment about your specific situation, which a tool can't give you. A few hours of a lawyer's time at the right moment is usually cheaper than the mistake.

If the answer is 3, add:

> If you need to find a licensed attorney, solicitor, barrister, or other authorised legal professional in your jurisdiction: your professional regulator's referral service is the fastest starting point (state bar in the US, SRA/Bar Standards Board in England & Wales, Law Society in Scotland/NI/Ireland/Canada/Australia, or your jurisdiction's equivalent). Many offer free or low-cost initial consultations.

### Role (the branching question — ask early)

> **How do you work litigation?** (This determines which pillars of the interview run — in-house gets reserves and board memos, firm-associate gets case theory and seed briefs, solo gets caseload economics plus the firm-associate brief work. It also sets defaults for /matter-intake, /portfolio-status, /oc-status, and every other skill's vocabulary.)
>
> **(a) In-house managing a portfolio** — matters, outside counsel, deadlines, demands, holds. You own many matters at once, most of which are run by outside firms. Status rollups and board memos are part of your job.
>
> **(b) At a firm doing brief drafting, discovery, deposition prep, document review** — you're the associate or paralegal responsible for actually producing the work product. One or a few matters, deep on each.
>
> **(c) Solo / small firm running a caseload** — you intake, triage, advise, and draft. No partner above you; no in-house reserve / board-memo layer. Economics are contingency or retainer, not billable hours to a large client.
>
> **(d) Something else** — describe in a sentence.

Record the answer in the practice profile's `## Role` section at the top (`in-house | firm-associate | solo | other`). Downstream skills read this to pick defaults (e.g., chronology mode, which commands are primary, which vocabulary to use).

**Branching rules for the rest of this interview:**

- `in-house` → run the **In-house path** (Pillars 1–3 below). Skip the firm-associate and solo sections.
- `firm-associate` → run the **Firm-associate path** (Parts A–D below). Skip the in-house portfolio / OC / board-memo questions and the solo caseload / economics questions.
- `solo` → run the dedicated **Solo path** (Sections S1–S3 below) — caseload, client expectations, contingency or retainer economics, office management — **then** run the Firm-associate path (Parts A–D) because solo practitioners still write briefs and work cases. Do NOT run the In-house path — reserves, ASC 450, board memos, and settlement-authority ladders up to a GC are not the right frame for a solo practice.
- `other` → ask for a one-sentence description, then pick the closest branch.
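
The branching rules above can be sketched as a routing table. A minimal sketch; `sections_for` and its `closest` parameter are hypothetical.

```python
FIRM_PARTS = ["Part A", "Part B", "Part C", "Part D"]
ROUTES = {
    "in-house": ["Pillar 1", "Pillar 2", "Pillar 3"],
    "firm-associate": FIRM_PARTS,
    # Solo runs its own sections first, then the firm-associate parts.
    "solo": ["S1", "S2", "S3"] + FIRM_PARTS,
}


def sections_for(role, closest=None):
    """Hypothetical router; `closest` is the branch chosen for role 'other'."""
    branch = closest if role == "other" else role
    if branch not in ROUTES:
        raise ValueError("ask for a one-sentence description, then pick a branch")
    return list(ROUTES[branch])
```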

### Which side do you mostly represent?

Ask this right after the role question. It's load-bearing for risk-calibration framing, demand-letter posture, discovery stance, and the way chronologies are built.

> **Which side do you mostly represent?** (This feeds /demand-draft, /demand-received, /subpoena-triage, /chronology, and /claim-chart — plaintiff framing treats demand letters as assertions and discovery as offensive, defense framing treats them as received and responsive.)
>
> **(a) Plaintiff / claimant** — you bring claims for individuals or businesses. Demand letters are assertions you draft and send. Discovery is offensive. Statute of limitations is a cliff you work against. Economics are often contingency.
>
> **(b) Defense / respondent** — you defend businesses or individuals against claims. Demand letters are received and triaged. Discovery is defensive. Exposure is assessed, reserved (in-house), tendered to insurance (where applicable).
>
> **(c) Both** — your practice regularly includes both. Ask for a default (plaintiff or defense); individual skills will ask per-matter when it matters.
>
> **(d) Varies by matter** — no strong default; every matter gets asked.

Record under `## Side` in the practice profile (`plaintiff | defense | both [default plaintiff/defense] | varies`). Branching rules for calibration that follows:

- **Plaintiff:** risk calibration is about case value, contingency economics, client expectations, statute of limitations exposure. Demand letters are the assertion. Discovery is offensive. Settlement-authority conversations are with the client, not a GC/board. (For firm-associate plaintiff-side: partner review replaces GC escalation.)
- **Defense:** risk calibration is about exposure, reserves (in-house only), settlement authority, insurance coverage. Demand letters are received and triaged. Discovery is defensive — responding, asserting privilege, narrowing.
- **Both / varies:** the interview captures the default and the skills (`demand-draft`, `subpoena-triage`, `matter-intake`, `chronology`, `claim-chart`) ask per-matter when the side changes the output.
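
A minimal sketch of how a downstream skill might read `## Side`, where the template stores the `both` value as `both — default plaintiff` or `both — default defense`. `side_for_matter` is hypothetical; `None` means "ask the user for this matter."

```python
import re
from typing import Optional


def side_for_matter(recorded: str, side_changes_output: bool) -> Optional[str]:
    """Hypothetical resolver; returns a side, or None to ask per matter."""
    if recorded in ("plaintiff", "defense"):
        return recorded
    # The template's format for the "both" answer.
    both = re.fullmatch(r"both — default (plaintiff|defense)", recorded)
    if both and not side_changes_output:
        return both.group(1)
    return None  # "varies", or "both" where the side affects the output
```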

### Practice setting

> Which best describes where you're practicing?
>
> 1. **Solo practitioner**
> 2. **Small firm (2–10)**
> 3. **Midsize firm**
> 4. **Large firm / Am Law**
> 5. **In-house** (company legal department)
> 6. **Government**
> 7. **Legal aid**
> 8. **Clinic**
> 9. **Other**

This refines escalation / supervision language in the practice profile:

- **Solo / small without hierarchy (1, 2):** Reframe authority-ladder questions as "when do you call in outside counsel or a colleague for a second opinion." Escalation maps to *consult* not *route for approval*.
- **Midsize / large firm / in-house / government (3, 4, 5, 6):** Ask the full escalation chain, authority ladder, and internal-contacts table.
- **Legal aid / clinic (7, 8):** Route toward the supervision model — supervising attorney of record, sign-off chain, review-queue mechanics.
- **Other (9):** Ask for a one-sentence description, then pick the closest branch.
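
The same mapping as a minimal sketch, keyed by the menu number. `escalation_mode` and the mode labels are hypothetical shorthand for the bullets above.

```python
def escalation_mode(setting: int) -> str:
    """Hypothetical mapping from the 1-9 practice-setting menu."""
    if setting in (1, 2):
        return "consult"        # second opinion, not approval routing
    if setting in (3, 4, 5, 6):
        return "full-chain"     # chain, authority ladder, contacts table
    if setting in (7, 8):
        return "supervision"    # supervising attorney, sign-off, review queue
    if setting == 9:
        return "describe"       # get a sentence, then pick the closest branch
    raise ValueError(f"not a menu option: {setting}")
```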

**Practices that don't fit the boxes.** If the user's practice doesn't match the options above (international arbitration, public international law, amicus-only, academic consulting, pro bono panel, tribal court, military justice, maritime, or anything else the standard categories assume away), offer: "It sounds like your practice doesn't fit my usual categories. Tell me about it in your own words — what you do, who for, what jurisdictions and forums, what the work looks like — and I'll build your profile from that instead of forcing you into boxes that don't fit. I'll skip or adapt the questions that don't apply." Then build the profile from the free-form description, flagging which template fields were filled, adapted, or left empty because they don't apply. A profile built from a forced fit is worse than a sparse profile built from what's actually true.

### What's connected?

> This plugin can work with: DMS (iManage), document storage (Google Drive, SharePoint, Box), Gmail, scheduled-tasks, CLM (Ironclad), eDiscovery (Everlaw, Relativity, DISCO, Aurora), legal research (CourtListener, Descrybe, Trellis), outside-counsel recommendations (TopCounsel). Let me check which connectors you have configured — features that need them will work, and features that don't will fall back gracefully instead of failing silently.

**Check what's actually connected, not what's configured.** A connector listed in `.mcp.json` is *available*. A connector that's actually responding is *connected*. These are different, and confusing them destroys trust. For each connector this plugin uses:

- If you can test the connection (call a simple MCP tool like a list or search), report ✓ only on a successful response.
- If you can't test (no way to probe from here), report ⚪ "configured but not verified — open your MCP settings to confirm" with a one-line how-to.
- Never report ✓ based on configuration alone.

For connectors that show as not connected, tell the user how to connect. Example phrasing: "Box isn't connected. In Claude Cowork: Settings → Connectors → Add → Box → sign in. In Claude Code: add the Box MCP to your config or via `/mcp`. This plugin works without it — you'll paste documents instead of pulling them — but connecting it makes document pulls automatic."

Then report findings in this form:

> - ✓ [Integration] — connected (tested)
> - ⚪ [Integration] — configured but not verified. Open your MCP settings to confirm.
> - ✗ [Integration] — not found. [Feature] will fall back to [manual alternative]. [How to connect.]

You don't need all of these. Core features work with file access alone.
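
A minimal sketch of the status rule. `probe` is a hypothetical stand-in for a simple MCP list or search call that raises on failure (`None` when there is no way to test). Treating a failed probe as ✗ is an assumption, on the reasoning that the feature has to fall back either way.

```python
from typing import Callable, Optional


def connector_status(configured: bool, probe: Optional[Callable[[], object]]) -> str:
    """Hypothetical check: only a successful call earns a check mark."""
    if not configured:
        return "✗"
    if probe is None:
        return "⚪"  # declared in .mcp.json, but nothing was tested
    try:
        probe()
    except Exception:
        return "✗"  # assumption: a failed call counts as not connected
    return "✓"


def failing_probe():
    """Hypothetical probe that simulates a dead connector."""
    raise ConnectionError("no response")
```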

Write the `## Role`, `## Who's using this`, and `## Available integrations` sections into the plugin config immediately after the opening. Add `## Outputs` with the work-product header rule per the CLAUDE.md template.

---

## In-house path (role == `in-house`)

*Skip this whole section if the user's role is `firm-associate` or `solo`.*

> I want to capture the frame you triage matters against — your risk calibration, the dispute landscape, and how you write. Once, so every matter intake reads from it. I'll offer defaults where there are reasonable ones. You can accept, edit, or leave blank to come back to.
>
> I'll also ask for seed documents along the way — prior board memos, reserve memos, litigation hold templates, exemplar demand letters, a sample risk memo. Ten to twenty total across the interview is the target. Anything below ten and I'll flag the practice profile as LIMITED DATA in the footer — skills will still run, but their outputs will be thinner because they're matching on weaker patterns. Templates-first: if you upload an exemplar, I'll read it and only ask about gaps rather than walking the full structure from scratch.
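
A minimal sketch of the footer rule: always date it, and flag it when fewer than ten seed documents came in. `footer` and the exact wording are hypothetical; defer to the template's footer format.

```python
from datetime import date

MIN_SEED_DOCS = 10  # below this, the profile is flagged LIMITED DATA


def footer(seed_docs: int, today: date) -> str:
    """Hypothetical footer text; only seed-document count drives the flag."""
    text = f"Last updated: {today.isoformat()}"
    if seed_docs < MIN_SEED_DOCS:
        text += f" | LIMITED DATA ({seed_docs} seed documents)"
    return text
```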

### Pillar 0 — Company profile

Team-level context. If another `-legal` plugin already has a `## Company profile` block populated, copy it here rather than re-enter.

- Org / legal entity
- Industry
- Public / private / subsidiary
- Regulated status
- Core jurisdictions (operational + frequent-fora)
- Headcount + legal team size
- Key internal contacts (GC, CFO, HR lead, Comms, CISO, Board lit/audit chair) — names + when to loop in
- This counsel's name and reporting line

### Pillar 1 — Risk calibration

> Before the structured questions: do you have an existing risk-calibration memo, a reserve-policy document, or an outside-counsel billing-guidelines doc I can read? Paste the contents, share file paths, or say 'no' and I'll walk the pillar question by question. If you share one, I'll extract the severity bands, materiality thresholds, and authority ladder and only ask about gaps.

If not:

**Risk appetite (2 min)** — in a sentence, how does this company approach litigation? (This feeds /matter-briefing and /portfolio-status — sets how conservative or aggressive every matter briefing is when calling a matter's risk tier.)

**Severity × likelihood (3–5 min)** — offer the default 3×3. Severity bands (dollar and non-dollar triggers). Likelihood bands. If unarticulated: "Fair. A lot of counsel don't. Want to sketch now, or leave the default?"
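
A minimal sketch of how captured dollar bands might turn into a tier. Every dollar figure, band name, and matrix cell is hypothetical (not the plugin's default 3×3).

```python
from bisect import bisect_right

SEVERITY_FLOORS = [100_000, 1_000_000]  # hypothetical starts of medium and high
MATRIX = {  # hypothetical; columns are low, medium, high severity
    "unlikely": ("low", "low", "medium"),
    "possible": ("low", "medium", "high"),
    "likely": ("medium", "high", "high"),
}


def risk_tier(amount, likelihood):
    """Hypothetical lookup of severity x likelihood."""
    band = bisect_right(SEVERITY_FLOORS, amount)
    return MATRIX[likelihood][band]
```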

**Materiality thresholds (2–3 min)** — reserve trigger, disclosure trigger, board/audit committee, GC-only escalation. *Seed doc opportunity:* reserve memo template or disclosure checklist.

**Settlement authority (1–2 min)** — dollar ladder, special carve-outs (structural relief requires board regardless of dollar).
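
A minimal sketch of a ladder with that carve-out. The rungs, approvers, and inclusive ceilings are hypothetical; record the user's own.

```python
LADDER = [(50_000, "this counsel"), (500_000, "GC"), (5_000_000, "CFO")]  # hypothetical


def settlement_approver(amount, structural_relief=False):
    """Hypothetical lookup; the carve-out is checked before any dollar rung."""
    if structural_relief:
        return "board"
    for ceiling, approver in LADDER:  # ascending order
        if amount <= ceiling:  # assumption: ceilings are inclusive
            return approver
    return "board"  # assumption: above the top rung goes to the board
```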

**Plain-English escalation (1 min).** Ask directly:

> When a matter needs something above your authority — a settlement offer above your band, a demand you can't answer alone, a hold decision that needs the GC — who does that go to? Give me a name, a role, or "I decide myself."

(Solo practitioners: "I decide myself" is the right answer; the question still matters for the record. If you loop in outside counsel for second opinions, name the firm.)

**Insurance profile (1–2 min)** — lines in force (D&O, EPL, Cyber, GL/E&O), carriers, limits, retentions, tendering protocol.

**Offer:** "If you didn't upload a risk-calibration memo, want me to write your risk calibration and authority ladder up as a standalone memo you can share and maintain?"

### Pillar 2 — Landscape

*Company profile lives in Pillar 0. Landscape is litigation-specific.*

- Business context (30 sec): one paragraph on what the company does and why it gets sued.
- Dispute patterns (2–3 min) — matter types, frequency, posture.
- Frequent adversaries (1–2 min).
- Outside counsel bench (2–3 min) — firms, lead partners, matter type, rate posture, engagement letter status. *Seed doc:* outside counsel guidelines. (This feeds /oc-status — the skill later drafts weekly status requests to these firms.)
- Frequent fora (30 sec).
- Document storage (2–3 min) — where matter docs live (filesystem, Drive, SharePoint, Box, Gmail, CLM, DMS, eDiscovery), default matter folder pattern, how docs get shared with OC.
- Conflicts clearance (1–2 min) — how this shop runs conflicts; who does it; hard block on intake or parallel.

### Pillar 3 — House style

> Before the structured questions: do you have a house-style guide, a template board memo, a hold-notice template, or exemplar demand letters I can read? Paste the contents, share file paths, or say 'no' and I'll walk the questions.

If not:

- Board / audit committee memo (2 min) — format, tone, cadence. *Seed doc:* recent board memo (redacted fine).
- Reserve memo — format and approver. *Seed doc:* sample reserve memo.
- Outside counsel directives — email format, cadence, budget posture.
- Privilege conventions — marking; default subjective-call posture (mark and flag); review mechanic (inline / queue / both). (This feeds /privilege-log-review — the skill applies your marking rules and review mechanic on every priv-log pass.)
- Legal hold — template, issuance protocol, refresh cadence. *Seed doc:* hold template. (This feeds /legal-hold — the skill issues, refreshes, and releases holds using your house template.)
- Escalation — channel norms, subject-line convention.
- Demand-letter practice — *not asked here.* Demand posture (tone, time limits, marking, signer) is set per matter, not per practice. `/litigation-legal:demand-intake` and `/litigation-legal:demand-draft` will ask when they need it — those calls depend on the relationship, the amount, and whether litigation is likely, and a practice-level default tends to mis-calibrate the specific letter. What the setup interview *does* want here: insurance-tender timing (who you notify and when, before sending) and materiality threshold for matter creation (below $X, record only; above, create a matter). Those are practice-level.
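
The matter-creation threshold in the last item can be sketched as a single comparison. `intake_action` is hypothetical, `threshold` is the user's $X, and treating an amount of exactly $X as matter-worthy is an assumption to confirm with the user.

```python
def intake_action(amount, threshold):
    """Hypothetical rule for a demand of the given amount."""
    # Assumption: an amount equal to the threshold creates a matter.
    return "record only" if amount < threshold else "create matter"
```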

**Offer:** "If you didn't upload a house-style guide or templates, want me to write your house-style rules up as a standalone style memo?"

---

## Solo path (role == `solo`)

*Skip this whole section if the user's role is `in-house` or `firm-associate`. Solo users run this path **and** the Firm-associate path that follows.*

> Solo practice is its own frame — caseload, client expectations, retainer or contingency economics, office management. The in-house world (ASC 450 reserves, board memos, outside-counsel oversight, settlement-authority ladders up to a GC) doesn't apply here, and I'm not going to pretend it does. The firm-world reserves questions don't apply either. What I need from you is the shape of your actual caseload and how you run your practice.
>
> A few seed documents help — a prior demand letter, a retainer agreement, a client-update email you'd be willing to share as an exemplar. Anything we can learn from saves a round trip later.

### Section S1 — Practice shape and caseload

- **Caseload size** — roughly how many active matters do you carry at once? What's too many?
- **Matter mix** — rough percentages: plaintiff vs defense, practice areas (e.g., PI, family, employment, small business disputes, landlord/tenant). No need to be precise; a sentence is enough.
- **Jurisdictions** — the state(s) and courts you primarily practice in. Include federal if relevant.
- **Typical case duration** — weeks, months, years? Useful for downstream skills to scale effort and deadline horizons.
- **Capacity flags** — is there a point where you stop accepting cases? How do you know you're over capacity?

### Section S2 — Client expectations and economics

*This replaces what the in-house path calls "risk calibration / reserve methodology / settlement authority ladder." Solos don't run reserves and don't escalate to a GC; the same decisions show up as client-facing economics.*

**Fee structure (the main driver).** Pick the one that fits most of your work:

- **Contingency** (default assumption for plaintiff-side PI, employment, consumer): what's your standard percentage? Pre-suit vs post-suit? What's the cost advance posture — client, firm, hybrid? At what exposure do you stop taking a case on contingency?
- **Hourly / retainer**: hourly rate, standard retainer, trust-account mechanics.
- **Flat fee**: which matter types, and the fee range.
- **Mixed**: describe the mix.
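
A rough sketch of how the rate tier and the cost arrangement both move what the client takes home. The rates, amounts, and function name are hypothetical. It assumes the fee is computed on the gross recovery and that firm-advanced costs are reimbursed afterward; the user's fee agreement may order these differently.

```python
from decimal import Decimal

CENT = Decimal("0.01")


def contingency_split(
    recovery: Decimal,
    firm_advanced_costs: Decimal,
    suit_filed: bool,
    pre_suit_rate: Decimal,
    post_suit_rate: Decimal,
) -> tuple[Decimal, Decimal]:
    """Return (attorney fee, client net) for one recovery."""
    rate = post_suit_rate if suit_filed else pre_suit_rate
    # Assumption: the fee is taken on the gross recovery, before costs.
    fee = (recovery * rate).quantize(CENT)
    # Assumption: costs the firm advanced are repaid out of the recovery.
    return fee, recovery - fee - firm_advanced_costs


# Hypothetical figures for illustration only.
for filed in (False, True):
    fee, net = contingency_split(
        Decimal("100000"), Decimal("5000"), filed, Decimal("0.33"), Decimal("0.40")
    )
    print(filed, fee, net)
# False 33000.00 62000.00
# True 40000.00 55000.00
```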

**Client expectations (2 min).** Ask directly:

- How often do you update clients on their matters (weekly, monthly, event-based)?
- What form do updates take — phone call, email, letter, client portal?
- What's your default posture on settlement conversations with the client (aggressive push to settle, let the client drive, case-dependent)?

**Exposure / case-value read (plaintiff-side).** What's your quick mental framework for deciding a case is worth taking? Examples: "liability clear, damages > $50K, statute has a year or more, client credible" — no judgment on the specifics; just capture yours.
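
The sample framework can be read as a checklist. This is a minimal sketch of that example only, not a recommended screen. The function and parameter names are hypothetical, and counting "a year" as 365 days is an assumption.

```python
from datetime import date


def unmet_criteria(
    liability_clear: bool,
    damages: int,
    sol_date: date,
    client_credible: bool,
    today: date,
) -> list[str]:
    """Return the criteria from the sample framework that a case misses."""
    checks = {
        "liability clear": liability_clear,
        "damages > $50K": damages > 50_000,
        # Assumption: "a year or more" means at least 365 days remain.
        "a year or more on the statute": (sol_date - today).days >= 365,
        "client credible": client_credible,
    }
    return [name for name, met in checks.items() if not met]


# Hypothetical case: strong on everything except time left on the statute.
print(unmet_criteria(True, 80_000, date(2025, 9, 1), True, date(2025, 1, 15)))
# ['a year or more on the statute']
```

Returning the missed criteria rather than a yes/no keeps the decision with the lawyer.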

**Exposure read (defense-side solo; less common but possible).** How do you tell acceptable exposure apart from exposure you need to raise with the client? Solo defense work is usually for individuals or small businesses without an insurance layer, so capture how you actually think about it.

**When you call for help.** Solos don't have a GC or a partner above them, but most have someone — co-counsel, a mentor, a local listserv, a bar committee. Who do you call for a second opinion, and on what kinds of matters?

> Give me a name, a role, or "nobody — I decide on my own."

**Client updates in writing (1 min).** *Seed doc opportunity:* a recent client update email or letter (redacted). This is the solo equivalent of an in-house board memo — it's how you communicate status to your stakeholder. If the user shares one, read it and extract the structure and tone for the house-style section.

### Section S3 — Office management and landscape

*Skip any question where the answer is obvious from earlier context.*

- **Statute of limitations tracking**: how do you track SOL cutoffs across the caseload? (Calendar, case-management software, a paper docket, memory; whatever's real.) This is the solo equivalent of the in-house "materiality / reserve trigger": missing an SOL is the failure mode that ends a solo career.
- **Case-management software**: Clio, MyCase, PracticePanther, Smokeball, Rocket Matter, paper files, spreadsheets, other.
- **Document storage**: Google Drive, Dropbox, OneDrive, local filesystem, the case-management tool's storage. Where do matter documents actually live?
- **Frequent fora**: courts you actually appear in.
- **Frequent adverse parties / counsel**: repeat players you see on the other side.
- **Bench of co-counsel / referral attorneys**: who do you associate in for cases outside your comfort zone? Who refers cases to you?
- **Conflicts clearance**: how do you run conflicts? A solo's version is usually informal (memory + a client list check), which is fine. Capture what it is.
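
Whatever tool the user names for SOL tracking, the underlying question is which cutoffs are closest. A minimal sketch, assuming the lawyer has already determined each cutoff date (nothing here computes a limitations period). The matter names, dates, function name, and 90-day window are hypothetical.

```python
from datetime import date


def sol_watchlist(
    docket: dict[str, date], today: date, window_days: int = 90
) -> list[tuple[str, int]]:
    """List (matter, days remaining) inside the window, most urgent first."""
    # Assumption: the 90-day default is a placeholder, not a house rule.
    remaining = [(matter, (cutoff - today).days) for matter, cutoff in docket.items()]
    # Negative counts are kept so an already-passed cutoff sorts to the top.
    urgent = [item for item in remaining if item[1] <= window_days]
    return sorted(urgent, key=lambda item: item[1])


# Hypothetical docket; cutoff dates are supplied by the lawyer.
DOCKET = {
    "Matter A": date(2025, 3, 1),
    "Matter B": date(2026, 6, 30),
    "Matter C": date(2025, 1, 10),
}
print(sol_watchlist(DOCKET, date(2025, 1, 15)))
# [('Matter C', -5), ('Matter A', 45)]
```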

### Solo house style

Skip the board-memo / reserve-memo / outside-counsel-directive questions entirely. Solo house style is:

- **Client update**: format, tone, cadence. *Seed doc:* a recent update letter or email.
- **Retainer / engagement agreement**: template. *Seed doc:* the exemplar (redacted is fine).
- **Privilege conventions**: marking; review mechanic.
- **Legal hold**: even for a solo, preservation matters when litigation is anticipated. Template, if any. *Seed doc:* a hold notice, if one has been issued.
- **Demand-letter practice**: *not asked here.* Demand posture (tone, time limits, marking, signer) is set per matter, not per practice. For a solo, "who signs" answers itself (you), and tone, marking, and timing depend on the specific dispute. `/litigation-legal:demand-intake` and `/litigation-legal:demand-draft` will ask when they need it.

**Offer:** "If you didn't upload a client-update exemplar or retainer, want me to write your house-style rules up as a standalone memo you can reuse?"

After Section S3, continue to the **Firm-associate path** below. Solo practitioners write briefs, build chronologies, and prep depositions like firm associates do — the case-theory and seed-brief work applies.
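
The role routing reduces to a small lookup. In this sketch the role values come from the interview, while the `PATHS` table and the function name are for illustration.

```python
# Interview paths each role walks after Part 0, in order.
PATHS = {
    "in-house": ["in-house"],
    "firm-associate": ["firm-associate"],
    # Solo runs its own path first, then the firm-associate path.
    "solo": ["solo", "firm-associate"],
}


def paths_for(role: str) -> list[str]:
    """Return the ordered interview paths for a role."""
    # For `other`, ask for a one-sentence description and pass the closest role.
    return list(PATHS[role])


print(paths_for("solo"))  # ['solo', 'firm-associate']
```

Solo is the only role with two entries, and it never reaches the in-house path.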

---

## Firm-associate path (role == `firm-associate` or `solo`)

> Before I touch a document, I need the theory. What's our story? What's theirs? What does the case turn on? Then I need to see how your firm writes — a brief you're proud of — so my drafts don't look like they came from somewhere else.

### Part A: The matter (2 min)

- Matter name, client, case number, court
- Our side (plaintiff / defendant)
- Partner and senior associate (skip if solo / small without hierarchy)
- Stage (pleadings, discovery, summary judgment, trial prep)
- Key dates coming up

### Part B: The theory — this is everything (3–4 min)

> Tell me our theory of the case. Not the complaint — the story. If you had to tell a jury why we win in two sentences, what are they?

- Our theory in a paragraph
- Their theory in a paragraph (know the other side)
- **The pivot fact** — the fact the case turns on
- Key facts for us
- Key facts against us (the ones you're worried about)
- The legal issue that matters most

### Part C: Seed documents (3–4 min)

> Two things:
>
> 1. **The case theory memo**, if one exists. If the theory lives in someone's head and not on paper, that's fine — we just captured it above.
>
> 2. **A prior brief in house style.** Not from this case — any case. The best one you've got. I'll learn your citation style, structure, tone, how you organize arguments. (This feeds /brief-section-drafter — every future brief section gets drafted in your extracted citation format, heading structure, and tone, not a generic template.)

**From the brief, extract:** citation format (Bluebook, ALWD, local rules), section structure, heading conventions, tone (aggressive / measured), length norms.

### Part D: Document review setup (1–2 min)

> Before the questions: do you have a privilege-log format, a chronology format, or a review-protocol doc I can read? Paste the contents, share file paths, or say 'no' and I'll ask one at a time.

If the user has nothing to share, ask about each of these in turn:

- eDiscovery platform (Everlaw, Relativity, DISCO, Aurora)
- Review protocol — coding categories, who makes priv calls
- Privilege log format
- Key custodians and date range

**Offer:** "If you didn't upload a priv-log or chronology format, want me to write your review protocol and priv-log format up as a standalone reference you can share with a review team?"

---

## Before writing — re-read

Before committing the plugin config, re-read every captured answer in order. This catches three categories of mistake:

1. **Contradictions between answers** — e.g., user said "fight everything" in risk appetite and "settle quickly" in demand-letter default. Surface both, ask which governs.
2. **Drifted specifics** — names, dates, thresholds that changed between sections. Confirm the final value.
3. **Skipped gaps worth naming** — sections left blank that the user might want to complete now rather than via `--redo`.

Also: if the role is `firm-associate`, double-check that the pivot fact and the seed brief were captured. These are load-bearing. If either is missing, name it explicitly before writing.
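
Drift and missing load-bearing answers are mechanical to spot, while contradictions need judgment and are left out of this sketch. It assumes answers are held as `(section, field, value)` tuples; that shape, the field names, and the sample values are hypothetical.

```python
from collections import defaultdict

LOAD_BEARING = ("pivot fact", "seed brief")


def prewrite_issues(role: str, answers: list[tuple[str, str, str]]) -> list[str]:
    """Flag drifted specifics and missing load-bearing answers."""
    seen: defaultdict[str, set[str]] = defaultdict(set)
    for _section, field, value in answers:
        if value.strip():  # blank answers count as not captured
            seen[field].add(value.strip())

    # Drift: the same field was given more than one distinct value.
    issues = [f"drifted: {field}" for field, values in seen.items() if len(values) > 1]

    if role == "firm-associate":
        issues += [f"missing: {field}" for field in LOAD_BEARING if field not in seen]
    return issues


# Hypothetical answers.
ANSWERS = [
    ("Part A", "trial date", "June 2"),
    ("Part B", "trial date", "June 9"),
    ("Part B", "pivot fact", "date notice was received"),
    ("Part C", "seed brief", ""),
]
print(prewrite_issues("firm-associate", ANSWERS))
# ['drifted: trial date', 'missing: seed brief']
```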

## Writing the practice profile

Write the completed practice profile to the plugin config, using the template at `${CLAUDE_PLUGIN_ROOT}/CLAUDE.md` as the section scaffold. Fill every section captured; leave `[PLACEHOLDER]` for sections the user skipped. Date the footer.

**Section gating by role:**

- `in-house` → full in-house structure (Company profile, Risk calibration with ASC 450 / reserve / board-memo rows, Outside counsel bench, Board/audit committee memo). Omit or mark N/A for solo-only sections (fee structure, retainer, contingency).
- `firm-associate` → firm-world structure (case theory, pivot fact, partner review, seed brief). Omit reserve / board-memo / ASC 450 sections; omit solo fee / retainer sections.
- `solo` → solo structure (caseload, fee structure, client expectations, SOL tracking, retainer or contingency, office management) **plus** the firm-associate sections (case theory, seed brief). Omit in-house reserve / ASC 450 / board-memo / settlement-authority-ladder-to-GC sections entirely — they are not the right frame for a solo practice and including them as placeholders adds noise rather than structure.

Where a template section carries in-house-only vocabulary ("ASC 450 reserves", "board / audit committee memo"), either omit the section for non-in-house roles or translate the vocabulary into the equivalent solo or firm-associate concept. Solo equivalent of "board memo" is "client update letter." Solo equivalent of "reserve methodology" is "case-value read" (plaintiff) or "exposure read" (defense). Do not carry the accounting-standard language into a solo profile.
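
A minimal sketch of the vocabulary rule: translate the terms that have a solo equivalent, then scan the draft for in-house language that slipped through. The mappings come from the paragraph above. The function names and the exact pattern list are assumptions, and a `both/varies` user is assumed to be passed in as their captured default side.

```python
import re

RESERVE_EQUIVALENT = {"plaintiff": "case-value read", "defense": "exposure read"}

# Assumption: an illustrative pattern list, not an exhaustive one.
# Word boundaries keep "preserve" from matching "reserve".
IN_HOUSE_ONLY = re.compile(
    r"\b(ASC 450|reserves?|board memo|audit committee)\b", re.IGNORECASE
)


def solo_term(term: str, side: str) -> str:
    """Translate an in-house term into its solo equivalent, if one exists."""
    if term == "board memo":
        return "client update letter"
    if term == "reserve methodology":
        return RESERVE_EQUIVALENT[side]
    return term


def leaked_terms(profile: str) -> list[str]:
    """Return in-house vocabulary found in a solo profile draft."""
    return IN_HOUSE_ONLY.findall(profile)


print(solo_term("reserve methodology", "plaintiff"))  # case-value read
print(leaked_terms("Preserve documents. ASC 450 reserves: N/A"))
# ['ASC 450', 'reserves']
```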

**LIMITED DATA flag:** if fewer than 10 seed documents were shared across the interview, add a `> LIMITED DATA` note at the top (under the written-on date): "This practice profile was written from [N] seed documents and interview answers. Downstream skills will operate but outputs will be thinner until more exemplars are added. Re-run `/cold-start-interview --redo` after collecting more templates to sharpen calibration."

## Gap surfacing

After the interview, before writing, summarize and **wait for an answer**:

> Here's what I captured. Gaps I noticed:
> - [list any skipped sections, placeholders left blank, questions where the user said "come back later"]
>
> Want to fill any of these now, or leave them as placeholders? You can also fill them later via `/litigation-legal:cold-start-interview --redo` or by editing the plugin config directly. This one is worth thinking about before I write: [name the most important gap and why].

Do not proceed to writing until the user answers.
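
One way to build the gap list is to walk the draft and collect each heading that still holds a `[PLACEHOLDER]`. This sketch assumes the draft uses markdown `#` headings; the function name and sample text are hypothetical. It won't catch "come back later" answers, which have to be tracked during the interview.

```python
def sections_with_gaps(draft: str) -> list[str]:
    """Return headings whose body still contains a placeholder, in order."""
    gaps: list[str] = []
    heading = "(top of file)"  # label for text before the first heading
    for line in draft.splitlines():
        # Assumption: every line starting with "#" is a markdown heading.
        if line.startswith("#"):
            heading = line.lstrip("#").strip()
        elif "[PLACEHOLDER]" in line and heading not in gaps:
            gaps.append(heading)
    return gaps


# Hypothetical draft.
DRAFT = """## Fee structure
Contingency
## SOL tracking
Tool: [PLACEHOLDER]
Backup: [PLACEHOLDER]
## Seed brief
[PLACEHOLDER]
"""
print(sections_with_gaps(DRAFT))  # ['SOL tracking', 'Seed brief']
```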

## After writing

**Show what this plugin can do.** Before closing, offer:

> **Want to see what I can help with?**

If yes, show this tailored list (not a generic template — these are the concrete things this plugin does best):

> **Here's what I'm good at in litigation practice:**
>
> - **Intake a new matter** — e.g., "Uniform intake questions, writes matter.md + history.md, appends to the portfolio log." Try: `/litigation-legal:matter-intake`
> - **Triage an inbound demand** — e.g., "Options analysis, portfolio cross-check, handoff to matter intake if it graduates." Try: `/litigation-legal:demand-received`
> - **Draft a demand letter** — e.g., "Privilege / FRE 408 gate, .docx output, post-send checklist, matter-creation offer." Try: `/litigation-legal:demand-draft`
> - **Build a deposition outline** — e.g., "Docs + topics + impeachment + exhibits, tied to case theory." Try: `/litigation-legal:deposition-prep`
> - **Issue or refresh a legal hold** — e.g., "Draft the hold memo, update the log, schedule a refresh." Try: `/litigation-legal:legal-hold`
> - **Portfolio rollup** — e.g., "Risk distribution, upcoming deadlines, stale matters across the active portfolio." Try: `/litigation-legal:portfolio-status`
>
> **My suggestion for your first one:** Run `/portfolio-status` — it shows you at a glance where the portfolio sits, and it's zero-input to try. Or tell me what's on your plate and I'll pick.

This solves the cold-start problem (the supervisor doesn't know what to do first) and the value-prop problem (they don't know what the plugin can do) in one offer. Make the list specific. Skip this step if the supervisor already named a concrete first task during the interview.


- If `in-house`: "The in-house practice profile is now written. Every matter intake will read from it. Want to run `/litigation-legal:matter-intake` on your most live matter to see it in action?"
- If `firm-associate`: "Here's the theory as I captured it. Read the pivot fact — did I get it right? What's the next deadline? Let's start there."
- If `solo`: "Your solo practice profile is written — caseload shape, fee economics, how you run the office — plus the case-theory and brief-style work for a live matter. Want to run `/litigation-legal:matter-intake` on your most live matter and see what the intake looks like with your configuration?"

### Close with the "you can change anything later" note

> "Your practice profile is at `~/.claude/plugins/config/claude-for-legal/litigation-legal/CLAUDE.md` — a plain text file you can read and edit directly. Anything you answered can be changed:
>
> - Edit the file directly for a quick change
> - Run `/litigation-legal:cold-start-interview --redo` for a full re-interview
> - Run `/litigation-legal:cold-start-interview --new-matter` to reuse the practice profile on a new matter (firm-associate / solo)
> - Run `/litigation-legal:cold-start-interview --check-integrations` to re-check what's connected
>
> The sections people adjust most: for in-house, the **severity × likelihood thresholds** and the **outside counsel bench**; for firm associate, the **case theory** (especially the pivot fact) and the **house brief style** extracted from the seed brief; for solo, the **fee structure** (contingency percentage or hourly rate) and the **side default** (plaintiff / defense) — a wrong default there skews every demand-letter and chronology output. When an output feels off, the fix is usually here."

### Before your first matter

> **Connect a research tool.** Without one, I'll flag every citation as unverified; with one, I verify citations against a current database. In Cowork: Settings → Connectors. In Claude Code: authorize when a skill prompts you.

<!-- COLLATERAL LINKS: when onboarding collateral exists, add here:
     "Want a walkthrough? [Watch the 3-minute intro](URL) or [read the getting-started guide](URL)." -->

### Your practice profile learns

After writing the practice profile, close with this note:

> **Your practice profile learns.** It gets better as you use the plugins:
>
> - When a skill's output feels off, that's usually a position to tune. The output will tell you which one.
> - You can always say "update my playbook to prefer X" or "change my escalation threshold to Y" and the relevant skill will write the change.
> - Run `/cold-start-interview --redo <section>` to re-interview one part, or edit the config file directly.
>
> Ten minutes of setup gets you a working profile. A month of use gets you one that reads like you wrote it yourself.

## What this skill does not do

- Decide the framework for the user. Defaults are starting points; the user's judgment is the actual content.
- Pretend gaps aren't there. Better to leave `[PLACEHOLDER]` honestly than to invent a threshold.
- Fight the user. If they say "I don't have that yet," note it and move on.
- Read personal `~/CLAUDE.md` or other ambient context without asking.
