---
name: customize
description: >
  Guided customization of your litigation practice profile — change one thing
  without re-running the whole cold-start interview. Adjust practice role,
  side (plaintiff / defense / mixed), risk calibration, landscape, house
  style, escalation contacts, severity vocabulary, or matter workspace
  paths. Use when the user says "change my [thing]", "update my profile",
  "edit my config", or "customize".
argument-hint: "[section name, or describe what you want to change]"
---

# /customize

## When this runs

The user typed `/litigation-legal:customize`. They want to change something
in their litigation profile — a risk calibration, a house style rule, an
escalation contact, a landscape note — without re-running the whole
cold-start interview and without hand-editing YAML.

## What to do

1. **Read the config.** Read
   `~/.claude/plugins/config/claude-for-legal/litigation-legal/CLAUDE.md`
   (and `~/.claude/plugins/config/claude-for-legal/company-profile.md` one
   level up). If the plugin config does not exist or still contains
   `[PLACEHOLDER]` values, say:

   > You haven't run setup yet. Run `/litigation-legal:cold-start-interview`
   > first — customize is for adjusting a profile you already have.

2. **Show the customizable map.** List what's in the profile, grouped as
   follows, with a one-line summary of each group's current value:

   - **Company / who you are** — name, industry, jurisdictions, stage, practice
     setting *(shared across all 12 plugins — changes flow through
     `company-profile.md`)*
   - **Practice role** — in-house counsel / outside counsel / solo / clinic
   - **Side** — plaintiff / defense / mixed, and any posture nuances (class
     action defense, regulatory enforcement defense, commercial
     plaintiff, etc.)
   - **Risk calibration** — what counts as high / medium / low risk on an
     inbound demand, subpoena, or new matter; escalation triggers
   - **Landscape** — regular adversaries, friendly and unfriendly venues,
     judges to know, standing outside counsel (OC) relationships
   - **House style** — brief style, declaration format, demand letter
     template, deposition outline structure, legal hold template
   - **Severity vocabulary map** — how you translate severity labels across
     client / internal / court-facing outputs
   - **People** — matter leads, in-house team, outside counsel by matter
     type, escalation chain
   - **Workflow** — matter workspaces, portfolio log, OC status cadence,
     legal hold refresh cadence
   - **Integrations** — document storage / e-filing / calendar / Slack
     status, fallbacks

3. **Ask what they want to change.**

   > What would you like to adjust? Pick a section, or describe the change in
   > your own words.

4. **Make the change.** Show the current value, ask for the new value, explain
   what changes downstream, get the user's confirmation, then write it to the
   config.

   Examples:
   - *Side mixed → defense-only:* "`/matter-intake` will stop asking the
     plaintiff-side questions. `/demand-draft` will still work for
     defense-side pre-suit demands but the starting frame will be different."
   - *Risk calibration tightened so more items count as high risk:* "More
     inbound demands and subpoenas will route through `/matter-briefing` and
     `/oc-status`."
   - *New standing OC for IP matters:* "`/oc-status` will include this firm
     in weekly sweeps for IP-tagged matters."

5. **For shared-profile changes** (company name, industry, jurisdictions,
   practice setting, stage): write to
   `~/.claude/plugins/config/claude-for-legal/company-profile.md` and note:

   > This change affects all 12 plugins — any plugin that reads your
   > jurisdiction footprint now sees [new value].

6. **Close.**

   > Done. Your next output will reflect the change. Anything else? You can
   > run `/litigation-legal:customize` anytime.
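
The setup check in step 1 and the choice of file in steps 4 and 5 can be
sketched in Python. This is a minimal sketch, not how the skill is
implemented. The two paths and the `[PLACEHOLDER]` marker come from the steps
above. The function names and the snake_case field keys are hypothetical.

```python
import os
import tempfile
from pathlib import Path

# Config directory named in steps 1 and 5.
CONFIG_ROOT = Path(
    os.path.expanduser("~/.claude/plugins/config/claude-for-legal")
)

# Step 5 fields. The snake_case keys are hypothetical labels.
SHARED_FIELDS = {
    "company_name", "industry", "jurisdictions", "practice_setting", "stage",
}


def plugin_config(root: Path) -> Path:
    """Hypothetical helper: path to the litigation plugin's config."""
    return root / "litigation-legal" / "CLAUDE.md"


def needs_setup(root: Path = CONFIG_ROOT) -> bool:
    """Hypothetical helper for step 1: True if setup has not been completed."""
    config = plugin_config(root)
    if not config.is_file():
        return True
    # Matches both "[PLACEHOLDER]" and "[PLACEHOLDER — ...]" values.
    return "[PLACEHOLDER" in config.read_text(encoding="utf-8")


def write_target(field: str, root: Path = CONFIG_ROOT) -> Path:
    """Hypothetical helper for steps 4 and 5: the file that gets the change."""
    if field in SHARED_FIELDS:
        return root / "company-profile.md"
    return plugin_config(root)


# Demo against a throwaway directory so no real profile is touched.
with tempfile.TemporaryDirectory() as tmp:
    demo_root = Path(tmp)
    print(needs_setup(demo_root))  # True (no config file yet)
    plugin_config(demo_root).parent.mkdir()
    plugin_config(demo_root).write_text("Side: mixed\n", encoding="utf-8")
    print(needs_setup(demo_root))  # False
    print(write_target("industry", demo_root).name)  # company-profile.md
    print(write_target("side", demo_root).name)  # CLAUDE.md
```

When `write_target` returns `company-profile.md`, the change is shared, so
that is the cue to show the "affects all 12 plugins" note from step 5.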

## Guardrails

- **Never delete a section.** If the user wants to "remove" a matter type
  from scope, offer to mark it `[Not currently handled]` and explain how
  intake routing changes.
- **Flag internal inconsistency.** If the change would make the profile
  inconsistent (e.g., plaintiff-only side + defense-only OC roster; or
  "high volume" portfolio + no matter workspaces configured), flag the
  tension.
- **Flag guardrail degradation.** The FRE 408 / privilege gate on
  `/demand-draft`, the privilege header on matter outputs, source
  attribution tags, `[verify]` tags on cited authorities, the `[review]`
  flag, and the "do not file without attorney review" framing are all
  load-bearing. Do not remove them.
- **One change at a time.** Don't re-run the whole interview.
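
The first three guardrails can be sketched as checks on a proposed change.
This is a minimal sketch, assuming the profile has been loaded into a simple
structure. The `Profile` class, its fields, the guardrail keys, and the
function names are all hypothetical; only the `[Not currently handled]`
marker and the two example conflicts come from the list above.

```python
from dataclasses import dataclass

NOT_HANDLED = "[Not currently handled]"

# Hypothetical keys, one per load-bearing item in the guardrails list.
LOAD_BEARING = {
    "fre_408_privilege_gate", "privilege_header", "source_attribution_tags",
    "verify_tags", "review_flag", "attorney_review_framing",
}


@dataclass
class Profile:
    """Hypothetical in-memory view of the profile, not the real file format."""
    side: str                # "plaintiff", "defense", or "mixed"
    oc_roster_sides: set     # sides the OC roster covers
    portfolio_volume: str    # e.g. "high"
    matter_workspaces: list  # configured workspace paths
    matter_types: dict       # matter type -> status text
    guardrails: set          # guardrail keys currently enabled


def retire_matter_type(profile: Profile, matter_type: str) -> None:
    """Never delete: keep the entry and mark it as not handled."""
    if matter_type not in profile.matter_types:
        raise KeyError(matter_type)
    profile.matter_types[matter_type] = NOT_HANDLED


def inconsistencies(profile: Profile) -> list:
    """Return a message for each of the two example conflicts that applies."""
    found = []
    if profile.side == "plaintiff" and profile.oc_roster_sides == {"defense"}:
        found.append("plaintiff-only side with defense-only OC roster")
    if profile.portfolio_volume == "high" and not profile.matter_workspaces:
        found.append("high volume portfolio with no matter workspaces")
    return found


def removed_guardrails(before: Profile, after: Profile) -> set:
    """Return the load-bearing items that the change would drop."""
    return (before.guardrails - after.guardrails) & LOAD_BEARING


# Illustrative profile that trips both example conflicts.
example = Profile("plaintiff", {"defense"}, "high", [], {"IP": "active"},
                  set(LOAD_BEARING))
retire_matter_type(example, "IP")
print(example.matter_types["IP"])     # [Not currently handled]
print(len(inconsistencies(example)))  # 2
```

In this sketch the two checks carry different weight: `inconsistencies`
returns tensions to flag to the user, while a non-empty result from
`removed_guardrails` means the change should not be written.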
