---
name: demand-draft
description: Draft a demand letter from a completed intake, gated on a privilege / FRE 408 / waiver / admission checklist, with a .docx output, post-send checklist, and an offer to create a matter. Use when the user says "draft the demand", "write the [type] letter", or has a finished demand intake ready to turn into a sendable draft.
argument-hint: "[slug] [--skip-gate] [--version=N]"
---

# /demand-draft

1. Load `~/.claude/plugins/config/claude-for-legal/litigation-legal/demand-letters/[slug]/intake.md`. Refuse if the file is missing or, for material demands, if the strategic block is empty.
2. Load `~/.claude/plugins/config/claude-for-legal/litigation-legal/CLAUDE.md` → demand-letter practice, house style, seed-doc table.
3. Follow the workflow and reference below.
4. Run the pre-draft gate: privilege filter, admission risk, accord-and-satisfaction, FRE 408 posture, waiver scan, tone, factual accuracy. Do not proceed until each is engaged.
5. Template select: seed doc if provided in `~/.claude/plugins/config/claude-for-legal/litigation-legal/CLAUDE.md`; else soft template for the demand type.
6. Draft in-chat for review. Iterate until user approves.
7. Write `~/.claude/plugins/config/claude-for-legal/litigation-legal/demand-letters/[slug]/draft-v[N].docx` using the docx skill.
8. Write `~/.claude/plugins/config/claude-for-legal/litigation-legal/demand-letters/[slug]/checklist.md` (post-send checklist).
9. Assess materiality per heuristic; offer to create a matter. If yes: hand off to `matter-intake` with pre-populated fields.

---

# Demand Draft

## Purpose

Take a completed intake and produce a sendable draft. Most of the value is in refusing to draft until privilege, waiver, admission, and settlement-communication posture have been consciously addressed — the failure mode is a letter that waives privilege or constitutes an admission because no one paused to check.

## Record fidelity — quotes and pinpoints

Demand letters are advocacy, and every quoted line from a contract, an email, or a prior communication becomes an assertion the counterparty will test. The canonical statement of this rule lives in the shared guardrails of the plugin's `CLAUDE.md`; it is repeated here.

**Verbatim quotes must be verbatim.** Never put quotation marks around words attributed to the counterparty, their counsel, a witness, or any document unless you have the exact passage in front of you. When you want to characterize without the exact words:

- **Paraphrase without quotation marks**, with a placeholder: "Your [date] email stated X `[verify exact quote — email cite pending]`."
- **Never fill the gap.** A misquoted contract provision in a demand letter is the fastest way to lose credibility with opposing counsel on the first round.
- Every `[verify exact quote]` must be flagged in the reviewer note before the letter leaves.
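
The verbatim rule can be partly mechanized. This is a minimal sketch, assuming the draft and the source documents are available as plain text; the function `unsupported_quotes` and its matching rules are illustrative, not part of the skill.

```python
import re

# Assumption: only straight or curly double quotes mark a quotation.
QUOTED = re.compile(r'["\u201c]([^"\u201c\u201d]+)["\u201d]')


def _squash(text: str) -> str:
    """Collapse line breaks and repeated spaces so wrapping does not matter."""
    return " ".join(text.split())


def unsupported_quotes(draft: str, sources: list[str]) -> list[str]:
    """Hypothetical helper: quoted passages not found word for word in any source."""
    record = [_squash(source) for source in sources]
    missing = []
    for quote in QUOTED.findall(draft):
        # Ignore a trailing comma or period placed inside the closing quote mark.
        needle = _squash(quote).rstrip(",.")
        if not any(needle in document for document in record):
            missing.append(quote)
    return missing


draft = 'You wrote "we will ship by Friday," and later "payment is waived."'
sources = ["Thanks. We expect that we will ship by\nFriday at the latest."]
print(unsupported_quotes(draft, sources))  # ['payment is waived.']
```

A match shows only that the words appear somewhere in the record. It does not confirm the speaker, the date, or the context, and quotes altered with ellipses or brackets will be flagged for a human to check.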

**Pinpoint cites must support the whole proposition.** If the demand asserts "Section 4.2 requires payment within 30 days upon invoice receipt," the cited section must cover the obligation AND the trigger AND the window. If it only covers one, split the cite (e.g., "Section 4.2 (payment obligation); Section 4.3 (30-day window)") or narrow the proposition. A contract cite that backs part of the demand is how the counterparty replies with the full text and flips the posture.
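
One way to picture the pinpoint rule is as set coverage: the cited sections together must cover every element of the proposition. In this sketch the helper name and the section-to-element mapping are hypothetical; a person reading the contract supplies the mapping.

```python
def uncovered_elements(required: set[str], cites: dict[str, set[str]]) -> list[str]:
    """Hypothetical helper: elements of the proposition that no cited section supports."""
    covered = set().union(*cites.values())
    return sorted(required - covered)


required = {"obligation", "trigger", "window"}

# Hypothetical coverage: a single cite that supports only the payment obligation.
single = {"Section 4.2": {"obligation"}}
print(uncovered_elements(required, single))  # ['trigger', 'window']

# Hypothetical coverage: a split cite whose second section supplies the rest.
split = {"Section 4.2": {"obligation"}, "Section 4.3": {"trigger", "window"}}
print(uncovered_elements(required, split))  # []
```

A non-empty result means adding a cite or narrowing the sentence.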

## Candor about weak arguments

When the law or the record is against a point, don't dress it up as solid. When an argument in the demand is weak — the contract language is ambiguous, the authority cuts the other way, the damages theory is a stretch — flag it for the sender:

> "The [claim / theory] here is weak because [authority / fact]. Options: (a) press it and frame as `[alternative framing]`, (b) drop it and rely on [stronger claim], (c) keep it as a hook but hedge the language. `[review — strategic call]`."

A demand letter that over-asserts gets a response that catalogs every overreach, shifts leverage, and burns the next round. The strongest demand letter is the one that concedes what's weak so the counterparty can't.

## Echo vs repeat

If the matter has prior correspondence, echo the key terms — the same characterization of the breach, the same framing of the core obligation, the same name for the transaction. Don't lift whole sentences. A demand letter that reads like a copy-paste of the prior one signals that nothing has changed; the new letter should advance the posture (new facts, new deadline, new consequence), not restate it.

> **External deliverable:** the drafted demand letter is sent to counterparty. Do NOT include a `PRIVILEGED & CONFIDENTIAL — ATTORNEY WORK PRODUCT — PREPARED AT THE DIRECTION OF COUNSEL` header on the outgoing letter. The post-send checklist and the intake file are internal work product and do carry the header.

## Side context

Drafting a demand letter is inherently an assertion — the sender is making a claim. Read `## Side` in the practice profile:

- **Plaintiff / claimant** (default for this skill): demand-draft aligns with the posture. The letter is the claim. Tone, consequence language, and relief demanded all flow from the plaintiff-side playbook.
- **Defense / respondent**: demand-drafts are less common from defense but do happen — a defense practitioner may send a counter-demand, a demand for contribution, or a demand letter in an unrelated matter. Confirm before drafting: "You said defense is your default. Is this matter plaintiff-posture for you (you're asserting a claim), or is this a different posture?"
- **Both / varies**: ask per-draft which posture applies. The draft's tone and default signer may differ.

For in-house defense practitioners who receive demand letters more than they send them, route to `demand-received` instead — that skill handles the inbound-triage case.

## Posture for this matter

Before the pre-draft gate, confirm the matter-level posture with the user (read the intake's `## Posture` section if present; ask if not):

> **Posture for this matter.** Demand-letter tone and terms are case-by-case, not a practice default. Ask:
> - **Tone:** measured / assertive / aggressive? (depends on the relationship, the amount, and whether litigation is likely)
> - **Response window:** what's reasonable given the claim? (14 days is common for payment demands; 30 days for cure; 7 days for cease-and-desist — but the contract or protocol may set it)
> - **Marking:** does this need a "without prejudice" or "without prejudice save as to costs" marking? (settlement communications do; assertions of claim often don't; jurisdiction matters — ask if unsure)
> - **Signer:** you, the client, the GC, instructed solicitor/counsel?
> Don't assume. Read the prior demand correspondence in the matter file if there is any — it establishes the register.

The answers drive tone and verb choice, the consequence language, the `Without prejudice` header (or its absence), the signature block, and the compliance deadline. Any posture item the intake did not capture gets captured here; do not fall back to a practice-level default.
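
The no-fallback rule amounts to treating a missing answer as a question to ask, never a value to fill. A small sketch, assuming the intake's posture has been parsed into a dict; the field keys and function name are illustrative.

```python
# Hypothetical keys for the four posture questions.
POSTURE_FIELDS = ("tone", "response_window", "marking", "signer")


def open_posture_questions(posture: dict[str, str]) -> list[str]:
    """Return the fields to ask the user about. No default is ever substituted."""
    return [field for field in POSTURE_FIELDS if not posture.get(field, "").strip()]


# An explicit "none" for marking is an answer; a blank signer is not.
posture = {"tone": "measured", "marking": "none", "signer": ""}
print(open_posture_questions(posture))  # ['response_window', 'signer']
```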

## Jurisdiction assumption

This draft assumes the jurisdiction identified in the intake and the forum's applicable settlement-communication rule (FRE 408 in federal, the state equivalent otherwise). Legal rules, deadlines, fee-shifting, and statutory hooks vary materially by jurisdiction. If the underlying facts touch a different forum, a different counterparty's home state, or a choice-of-law question, the draft may not apply as written — confirm before sending.

## Load context

- `~/.claude/plugins/config/claude-for-legal/litigation-legal/demand-letters/[slug]/intake.md` — required; refuse to proceed if missing
- `~/.claude/plugins/config/claude-for-legal/litigation-legal/CLAUDE.md` → Demand-letter practice (seed-doc paths, insurance-tender timing, materiality threshold for matter creation), house style (privilege markings, outside counsel directive format for tone reference). **Tone, compliance period, marking, and signer come from `## Posture for this matter` — they are matter-level, not practice-level.**
- `~/.claude/plugins/config/claude-for-legal/litigation-legal/matters/_log.yaml` — to check for existing related matters (same counterparty) and offer cross-link

### Strategic-block skipped handling

If the intake has `strategic_block: skipped` or `partial`, prompt the user before running the pre-draft gate:

> The intake skipped [all / some] of the strategic block (leverage, BATNA, tone, privilege filters). Drafting now will produce a usable letter but the strategic sections will be generic and flagged with `[SME VERIFY]`.
>
> - **Complete strategic block now** — pause, return to `/demand-intake [slug] --resume-strategic`
> - **Proceed anyway** — continue to pre-draft gate; downstream sections flagged

If "proceed anyway," every section of the draft that depends on a skipped strategic question gets `[SME VERIFY: [specific question]]` inline.
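
The prompt-then-flag behavior can be sketched as two small functions. The function names and the map from draft sections to strategic questions are assumptions for illustration.

```python
def needs_strategic_prompt(status: str) -> bool:
    """True when the intake's strategic_block value calls for the prompt."""
    return status in {"skipped", "partial"}


def flag_sections(
    sections: dict[str, str],
    depends_on: dict[str, list[str]],
    skipped: set[str],
) -> dict[str, str]:
    """Hypothetical helper: append one inline flag per skipped question a section needs."""
    flagged = {}
    for name, text in sections.items():
        gaps = [question for question in depends_on.get(name, []) if question in skipped]
        flagged[name] = text + "".join(f" [SME VERIFY: {question}]" for question in gaps)
    return flagged


sections = {"facts": "Facts text.", "consequences": "Consequences text."}
depends_on = {"consequences": ["leverage", "tone"]}  # assumed dependency map
result = flag_sections(sections, depends_on, skipped={"leverage"})
print(result["consequences"])  # Consequences text. [SME VERIFY: leverage]
```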

## Flags

- `--skip-gate` → bypass the pre-draft checklist. Available but logged; use only when the checklist was run separately and documented.
- `--version=N` → draft as `draft-vN.docx` (default: next version number)
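
The skill receives these flags as a slash-command argument string; the sketch uses `argparse` only as a stand-in to show how they could resolve to a filename. The helper names are hypothetical.

```python
import argparse
import re


def parse_args(argv: list[str]) -> argparse.Namespace:
    """Mirror the argument hint: [slug] [--skip-gate] [--version=N]."""
    parser = argparse.ArgumentParser(prog="demand-draft")
    parser.add_argument("slug")
    parser.add_argument("--skip-gate", action="store_true")
    parser.add_argument("--version", type=int, default=None)
    return parser.parse_args(argv)


def draft_filename(args: argparse.Namespace, existing: list[str]) -> str:
    """Use the explicit version if given, else one past the highest on disk."""
    if args.version is not None:
        return f"draft-v{args.version}.docx"
    matches = (re.fullmatch(r"draft-v(\d+)\.docx", name) for name in existing)
    highest = max((int(m.group(1)) for m in matches if m), default=0)
    return f"draft-v{highest + 1}.docx"


files = ["intake.md", "draft-v1.docx", "draft-v2.docx"]
# "example-slug" is a hypothetical slug.
print(draft_filename(parse_args(["example-slug"]), files))  # draft-v3.docx
```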

## The pre-draft gate

**This runs before any drafting. If the user doesn't engage with it, stop.**

```
PRE-DRAFT CHECKLIST — [slug]

1. Privilege filter
   Per intake privilege filters: [list]
   Confirm: none of these will appear in the draft?  [y/n]

2. Admission risk
   Per intake admission risk: [list]
   For each, is the phrasing controlled or removed?  [y/n per item]

3. Accord-and-satisfaction
   Per intake: [flagged risk, if any]
   Does the demand inadvertently satisfy or accept a separate claim?  [y/n]

4. Settlement-communication posture
   Research the settlement-communication protections applicable in the forum
   (FRE 408 in federal, the state equivalent otherwise). Note that protection
   attaches from conduct and context, not merely from labeling the communication.
   Intake says: [protected / not protected / case-by-case]
   Draft will [include / omit] settlement-communication markers, and will be
   structured so the substance — not just the label — supports the posture.
   Confirm.

5. Privilege waiver scan
   Will any sentence in the draft reveal the substance of our internal legal
   analysis (not just the conclusion)?  [y/n]
   If yes, rephrase before drafting.

6. Tone posture
   Intake says: [relationship-preserving / measured / scorched-earth]
   This will drive verb choice, framing, and consequence language. Confirm.

7. Factual accuracy
   Every fact in the draft must be verified. Not "probably true" — verified. List any facts that are not yet verified, and they will be flagged [VERIFY: ___] inline.
```

Proceed only when the user has engaged with each item. A checklist waved through without answers is worse than no checklist.
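
The stop condition can be sketched as a function that lists what still blocks drafting. The item keys and the function name are assumptions, and a non-blank answer is only a rough proxy for real engagement.

```python
# Hypothetical keys, one per checklist item, in checklist order.
GATE_ITEMS = (
    "privilege_filter",
    "admission_risk",
    "accord_and_satisfaction",
    "settlement_posture",
    "waiver_scan",
    "tone_posture",
    "factual_accuracy",
)


def gate_blockers(responses: dict[str, str]) -> list[str]:
    """Return reasons drafting cannot start; an empty list means proceed."""
    blockers = [
        f"{item}: no response"
        for item in GATE_ITEMS
        if not responses.get(item, "").strip()
    ]
    # Item 5: a "yes" means internal analysis would leak, so rephrase first.
    if responses.get("waiver_scan", "").strip().lower() in {"y", "yes"}:
        blockers.append("waiver_scan: rephrase before drafting")
    return blockers


responses = {item: "confirmed" for item in GATE_ITEMS}
responses.update(waiver_scan="y", tone_posture="")
print(gate_blockers(responses))
```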

## Template selection

### Step 1: Seed doc

Check `~/.claude/plugins/config/claude-for-legal/litigation-legal/CLAUDE.md` → Demand-letter practice → seed-doc table for the intake's demand type.

- **Seed doc provided:** read it. Match structure, tone, signature block, privilege markings, typical section ordering. The seed doc is the template.
- **No seed doc:** use the soft template below for the demand type.
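
The selection is a lookup with a fallback. A minimal sketch, assuming the seed-doc table has been read into a dict; the example path and the function name are illustrative assumptions.

```python
# "payment" is the intake's demand type for the payment demand skeleton.
SOFT_TEMPLATES = {
    "payment", "breach-cure", "cease-desist", "employment-separation", "preservation",
}


def select_template(demand_type: str, seed_table: dict[str, str]) -> tuple[str, str]:
    """Return ("seed", path) when a seed doc is listed, else ("soft", demand_type)."""
    seed_path = seed_table.get(demand_type, "").strip()
    if seed_path:  # a blank table cell counts as no seed doc
        return ("seed", seed_path)
    if demand_type not in SOFT_TEMPLATES:
        raise ValueError(f"no seed doc or soft template for {demand_type!r}")
    return ("soft", demand_type)


seed_table = {"payment": "seeds/payment.docx", "preservation": ""}  # hypothetical path
print(select_template("payment", seed_table))       # ('seed', 'seeds/payment.docx')
print(select_template("preservation", seed_table))  # ('soft', 'preservation')
```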

### Step 2: Soft templates (used only when no seed doc)

Each is a skeleton — headings and expected content. Deviate when the facts require.

**Payment demand skeleton:**
1. Parties and relationship context (1 paragraph)
2. Facts — the obligation and its source (contract § / invoice / order), dates
3. The default — what's owed, when due, what happened (or didn't)
4. Demand — specific amount, deadline, method of payment
5. Consequences — referral to counsel, interest, fees, collections, litigation
6. Preservation notice (if relevant)
7. Signature block

**Breach / cure notice skeleton:**
1. Parties and agreement (identify the contract — effective date, parties)
2. The obligation allegedly breached (contract section, plain language)
3. The breach — specific facts, dates, evidence available
4. Cure — what specifically would cure; cure period (from contract or reasonable)
5. Consequences of failure to cure — termination, damages, specific remedies in the contract
6. Preservation of rights
7. Signature block

**Cease & desist skeleton:**
1. Parties and our rights (trademark/copyright/contract/common law — identify the right)
2. The infringement / violation — specific acts, dates, evidence
3. Demand — cease immediately, remove, account for past use, confirm compliance in writing
4. Compliance deadline
5. Consequences of non-compliance — litigation, injunctive relief, statutory damages if applicable, fees
6. Preservation demand (documents, metadata, systems related to the alleged conduct)
7. Signature block

**Employment separation demand skeleton:**
1. Parties and relationship context (ex-employee, dates of employment)
2. The obligation — post-employment obligations breached (confidentiality, non-solicit, non-compete, IP assignment); cite the agreement
3. The specific conduct alleged
4. Demand — cease, return property/IP, confirm compliance, non-disparagement reinforcement if applicable
5. Consequences — litigation, injunctive relief, fee-shifting if in the agreement
6. Offer of informal resolution (if strategically appropriate)
7. Preservation demand
8. Signature block

**Preservation demand skeleton:**
1. Parties and context — what dispute is anticipated
2. Scope — categories of documents, data, systems, communications
3. Custodians — named individuals expected to have relevant material
4. Date range
5. Affirmative preservation obligation — suspend auto-delete, preserve metadata, preserve devices
6. Consequences of spoliation — adverse inference, sanctions, fee-shifting
7. Acknowledgment request
8. Signature block

## Drafting rules

0. **Installment-contract default for multi-lot goods disputes.** For any breach-of-contract demand involving a multi-delivery goods contract under the U.C.C. (multiple shipments, lots, or deliveries over time), default to the installment-contract framework of **U.C.C. § 2-612** — "substantial impairment of the value of the installment" — rather than § 2-601's perfect-tender rule or § 2-711's single-delivery buyer's-remedies framework.

Perfect tender under § 2-601 applies cleanly to single-delivery goods contracts. It does NOT transfer cleanly to installment contracts, where § 2-612 modifies the rule: a buyer can reject a nonconforming installment only when the nonconformity substantially impairs the value of that installment and cannot be cured; and can treat the whole contract as breached only when the nonconformity substantially impairs the value of the whole contract.

When drafting the demand letter for a multi-lot goods breach:

- Cite `[CITE: U.C.C. § 2-612 — installment contracts; substantial impairment of the installment]` as the primary framework, not § 2-601.
- Cite § 2-711 and § 2-712 (cover) as remedies flowing from breach, but state the breach standard in § 2-612 terms.
- Flag for the signer in a `[SIGNER NOTE:]` block above the draft: "This letter is drafted under U.C.C. § 2-612 (installment contracts), not § 2-601 (perfect tender). The two have materially different breach standards. Confirm the contract's delivery structure supports installment-contract characterization before sending."
- If the contract's delivery structure is unclear from the intake (e.g., the intake says "three lots delivered" but doesn't confirm whether the contract called for separate lot deliveries or a single shipment split for convenience), flag it `[VERIFY: is this an installment contract under § 2-612, or a single-delivery contract split into lots by shipping convenience?]` — do not silently assert § 2-612 applies.

Single-delivery breach: use § 2-601 perfect-tender framing. Installment: use § 2-612. Do not conflate them.

1. **Specificity over adjectives.** "On March 14, 2026, you sent X" beats "You repeatedly and improperly sent X." Adjectives are the draftsperson's tell that the facts are thin.

2. **Facts traceable to sources.** Every factual assertion maps to a document, date, or witness. If not verifiable yet: `[VERIFY: specific claim]`.

3. **Citations as placeholders.** `[CITE: statute/section/case]` wherever legal authority goes. Do not invent citations. If the user provided authorities in the intake, use them faithfully.

4. **Consequence language matches tone posture.**
   - `relationship-preserving`: "We hope to resolve this without further action."
   - `measured`: "If not cured within [N] days, we will consider our options, including litigation."
   - `scorched-earth`: "Failure to cure within [N] days will result in immediate legal action, including [specific relief]."

5. **Inline alternative phrasings.** Where tone could shift, the draft includes a compact alternative. Format:
   > *The attached invoice of $X remains unpaid.* [or more assertive: *You have failed to pay the attached invoice of $X, due [date].*]

6. **No settlement discussion on the record unless intended.** If the intake flagged the communication as not carrying settlement-communication protection in the forum, the draft does not include any offer to compromise, any "without prejudice" framing, or any language that could be characterized as a settlement communication. Remember that protection attaches from conduct and context; labeling alone is not a cure.

7. **Privilege markings per house style.** Apply `~/.claude/plugins/config/claude-for-legal/litigation-legal/CLAUDE.md` privilege conventions exactly.
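
Rules 0 and 4 are both lookups and can be sketched together. The function names, the delivery-structure labels, and the shortened flag text are assumptions, as is keeping § 2-612 as the flagged default when the structure is unclear.

```python
# Shortened stand-ins for the full flag text.
SIGNER_NOTE = "[SIGNER NOTE: drafted under § 2-612, not § 2-601; confirm delivery structure]"
VERIFY_FLAG = "[VERIFY: installment contract, or single delivery split into lots?]"

CONSEQUENCES = {
    "relationship-preserving": "We hope to resolve this without further action.",
    "measured": "If not cured within {n} days, we will consider our options, "
                "including litigation.",
    "scorched-earth": "Failure to cure within {n} days will result in immediate "
                      "legal action, including {relief}.",
}


def breach_framework(delivery: str) -> tuple[str, list[str]]:
    """Rule 0: return the breach standard and the flags that must travel with it."""
    if delivery == "single":
        return ("U.C.C. § 2-601", [])
    if delivery == "installment":
        return ("U.C.C. § 2-612", [SIGNER_NOTE])
    # Assumption: unclear structure keeps the § 2-612 default, but never unflagged.
    return ("U.C.C. § 2-612", [SIGNER_NOTE, VERIFY_FLAG])


def consequence_line(tone: str, n: int, relief: str = "[specific relief]") -> str:
    """Rule 4: an unknown tone raises KeyError instead of picking a default."""
    return CONSEQUENCES[tone].format(n=n, relief=relief)


standard, flags = breach_framework("unclear")
print(len(flags))  # 2
print(consequence_line("measured", 30))
```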

## Output

### Primary: `~/.claude/plugins/config/claude-for-legal/litigation-legal/demand-letters/[slug]/draft-v[N].docx`

Use the `docx` skill to produce a letter-formatted .docx:
- Letterhead / sender address block
- Date
- Recipient address block
- Re: line (concise; does not reveal privileged strategy)
- Salutation
- Body (per template + drafting rules)
- Closing
- Signature block per intake

### In-chat review

Show the draft as readable plain text for the user to review and request edits. Iterate before writing the final .docx. Once approved, write to disk.

### Send gate (closing note on the draft)

Append the following, set apart from the body, to the in-chat presentation and to any internal preview — it is a reviewer-facing note, not letter text, and is stripped before the letter goes out:

> This is a draft demand letter for attorney review, not a letter ready to send. Sending it may constitute an attorney communication, create FRE 408 (or state-equivalent) implications, and start the clock on disputes, counterclaims, and statutes. A licensed attorney reviews, edits, and takes professional responsibility before sending. Do not send this draft unreviewed.

### Citation verification

Every `[CITE:___]` placeholder — and any citation pulled from the intake or the seed doc — is unverified until a human runs it through a citator. Before sending, run a verification pass: check each case, statute, and regulation against a legal research tool (Westlaw, CourtListener, Trellis, Descrybe, or your firm's platform) for accuracy, good law status, and subsequent history. Fabricated or misquoted citations in sent demand letters and filed documents have resulted in sanctions.
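
A text scan can at least confirm that no placeholder or internal header is left in the outgoing letter. This sketch assumes the letter body is available as plain text; `send_blockers` is a hypothetical name, and a clean result says nothing about whether an authority is good law.

```python
import re

# Placeholder and reviewer-note prefixes used in drafts.
MARKER = re.compile(
    r"\[(?:CITE|VERIFY|SME VERIFY|SIGNER NOTE|verify exact quote)[^\]]*\]"
)


def send_blockers(letter: str) -> list[str]:
    """Return unresolved markers, plus a note if the work-product header is present."""
    found = MARKER.findall(letter)
    if "ATTORNEY WORK PRODUCT" in letter.upper():
        found.append("work-product header present")
    return found


letter = "Interest accrues under [CITE: statute]. Delivery was [VERIFY: date]."
print(send_blockers(letter))  # ['[CITE: statute]', '[VERIFY: date]']
```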

**Source attribution.** Tag every citation in the draft with where it came from: `[Westlaw]`, `[CourtListener]`, `[Trellis]`, `[Descrybe]`, or the specific MCP tool name for citations retrieved via a legal research connector; `[web search — verify]` for citations surfaced by web search; `[model knowledge — verify]` for citations the model recalled from training data; `[user provided]` for citations supplied in the intake or seed doc. Citations tagged `verify` carry higher fabrication risk than tool-retrieved citations and should be checked first. Never strip or collapse the tags — they are the signer's fastest signal about which citations to verify before the letter goes out.
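
The tags imply a review order, which can be sketched as a stable sort. The function name and the choice to rank untagged citations first are assumptions; the citation labels are placeholders, not real authorities.

```python
DASH = "\u2014"  # the dash character used inside the source tags


def review_order(citations: list[tuple[str, str]]) -> list[tuple[str, str]]:
    """Sort (citation, tag) pairs so the riskiest are checked first; tags are kept."""

    def risk(item: tuple[str, str]) -> int:
        tag = item[1]
        if not tag:
            return 0  # assumption: a missing tag is the worst case
        return 1 if tag.endswith("verify]") else 2

    return sorted(citations, key=risk)  # stable: draft order survives within a tier


citations = [
    ("Authority A", "[Westlaw]"),
    ("Authority B", f"[model knowledge {DASH} verify]"),
    ("Authority C", "[user provided]"),
    ("Authority D", f"[web search {DASH} verify]"),
]
print([name[-1] for name, _ in review_order(citations)])  # ['B', 'D', 'A', 'C']
```

The ordering sets priority only; every citation still goes through a citator.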

**No silent supplement.** If a research query to the configured legal research tool (Westlaw, CourtListener, Trellis, Descrybe, or firm platform) returns few or no results for an authority the draft needs, report what was found and stop. Do NOT fill the gap from web search or model knowledge without asking. Say: "The search returned [N] results from [tool]. Coverage appears thin for [issue]. Options: (1) broaden the search query, (2) try a different research tool, (3) search the web — results will be tagged `[web search — verify]` and should be checked against a primary source before relying, or (4) leave the `[CITE:___]` placeholder and stop here. Which would you like?" A lawyer decides whether to accept lower-confidence sources; the skill does not decide for them.
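
As control flow, the rule means thin coverage returns a question rather than triggering a fallback search. A rough sketch; the function name, the return shape, and the `min_results` threshold for "few" are assumptions.

```python
OPTIONS = (
    "broaden the search query",
    "try a different research tool",
    "search the web (tagged for verification)",
    "leave the [CITE:___] placeholder and stop",
)


def handle_results(tool: str, issue: str, results: list[str], min_results: int = 3) -> dict:
    """Pass results through, or stop and ask. No other source is queried here."""
    if len(results) >= min_results:  # assumed threshold for adequate coverage
        return {"status": "ok", "results": results}
    message = (
        f"The search returned {len(results)} results from {tool}. "
        f"Coverage appears thin for {issue}."
    )
    return {"status": "ask_user", "results": results, "message": message, "options": OPTIONS}


outcome = handle_results("CourtListener", "[issue]", results=[])
print(outcome["status"])  # ask_user
```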

### `~/.claude/plugins/config/claude-for-legal/litigation-legal/demand-letters/[slug]/checklist.md` — the post-send checklist

```markdown
[WORK-PRODUCT HEADER — per plugin config ## Outputs — differs by role; see `## Who's using this`. This header applies to the internal checklist file; the outgoing letter does NOT carry it.]

# Post-Send Checklist — [slug]

**Draft version sent:** [v1 / v2 / etc.]
**Sent date:** [YYYY-MM-DD — filled in after send]
**Signer:** [name]

## Pre-send (before the letter goes out)

- [ ] Final read-through by signer
- [ ] Factual accuracy: all [VERIFY] flags resolved
- [ ] Citations: all [CITE] placeholders filled and run through a citator to confirm good law (if live law is cited)
- [ ] Privilege markings applied per house style — note: this is an external deliverable; do not include the `PRIVILEGED & CONFIDENTIAL — ATTORNEY WORK PRODUCT` header in the version sent to counterparty
- [ ] Settlement-communication markers [present / absent] as intake specified, and substance aligns with posture
- [ ] Internal copies cleared (per intake distribution list)
- [ ] Insurance tender sent (if required per house practice)
- [ ] Conflicts confirmed (if not yet cleared)

**Before the letter is sent (the consequential act):** Read `## Who's using this` in `~/.claude/plugins/config/claude-for-legal/litigation-legal/CLAUDE.md`. If the Role is Non-lawyer:

> Sending this demand letter has legal consequences — it creates a record, can trigger statutes and counterclaims, and may waive privileges or constitute admissions. Have you reviewed this with an attorney? If yes, proceed. If no, here's a brief to bring to them:
>
> [Generate a 1-page summary: counterparty and dispute, the demand and deadline, tone posture, FRE 408 / settlement-communication status, privilege and admission risks flagged in the pre-draft gate, what could go wrong, what to ask the attorney before sending.]
>
> If you need to find a licensed attorney, solicitor, barrister, or other authorised legal professional in your jurisdiction: your professional regulator's referral service is the fastest starting point (state bar in the US, SRA/Bar Standards Board in England & Wales, Law Society in Scotland/NI/Ireland/Canada/Australia, or your jurisdiction's equivalent).

Do not mark as sent — do not execute the Send mechanics below — without an explicit yes.

## Send mechanics

- [ ] Delivery method executed: [certified / email / both]
- [ ] Proof of delivery retained (certified receipt, email read-receipt, courier confirmation)
- [ ] Copies sent per distribution list

## After send

- [ ] Compliance deadline calendared: [YYYY-MM-DD]
- [ ] Escalation plan if no response: [next step + date]
- [ ] Follow-up check-in calendared: [date — typically deadline + 2 business days]
- [ ] Matter created in `_log.yaml`: [yes / no — see materiality below]

## Materiality call

**Heuristic says:** [material / immaterial]
**Reason:** [demand type / exposure / counterparty type]
**Your call:** [material → create matter] [immaterial → demand-letters record only]

If material: `/litigation-legal:matter-intake` with `source: demand-letter` pre-populated from this intake.
```
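
The follow-up date in the checklist (typically deadline + 2 business days) can be computed as sketched here. It assumes a calendar-day response window, a Monday-to-Friday week, and a caller-supplied holiday set; the contract or forum may count days differently, and the dates and function name are illustrative.

```python
from datetime import date, timedelta


def add_business_days(start: date, days: int, holidays: frozenset = frozenset()) -> date:
    """Step forward one day at a time, counting only non-holiday weekdays."""
    current = start
    while days > 0:
        current += timedelta(days=1)
        if current.weekday() < 5 and current not in holidays:  # 0-4 are Mon-Fri
            days -= 1
    return current


sent = date(2026, 3, 13)               # hypothetical send date
deadline = sent + timedelta(days=14)   # assumed 14 calendar-day window
follow_up = add_business_days(deadline, 2)
print(deadline, follow_up)  # 2026-03-27 2026-03-31
```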

### Matter auto-creation offer

After drafting and writing the checklist, assess materiality per heuristic:

- **Default yes if ANY of:**
  - Demand type is `cease-desist`, `breach-cure`, `employment-separation`, or `preservation`
  - The dollar value of the desired outcome meets or exceeds the medium-severity band in `~/.claude/plugins/config/claude-for-legal/litigation-legal/CLAUDE.md`
  - Counterparty is a customer, competitor, or frequent adversary per landscape
- **Default no otherwise**
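
The heuristic is a plain OR over three tests. In this sketch the function and parameter names, the counterparty labels, and the dollar figures are assumptions; the real threshold comes from the practice profile.

```python
MATERIAL_TYPES = {"cease-desist", "breach-cure", "employment-separation", "preservation"}
MATERIAL_COUNTERPARTIES = {"customer", "competitor", "frequent adversary"}


def materiality_default(
    demand_type: str, amount: float, medium_band_floor: float, counterparty: str
) -> tuple[bool, str]:
    """Return the suggested default and a short reason. The user makes the final call."""
    if demand_type in MATERIAL_TYPES:
        return (True, f"demand type is {demand_type}")
    if amount >= medium_band_floor:
        return (True, "amount reaches the medium-severity band")
    if counterparty in MATERIAL_COUNTERPARTIES:
        return (True, f"counterparty is a {counterparty}")
    return (False, "no materiality trigger met")


# Hypothetical figures: a 20,000 payment demand against a 100,000 band floor.
print(materiality_default("payment", 20_000, 100_000, "customer"))
# (True, 'counterparty is a customer')
```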

Present the call:
> Materiality heuristic: [result]. [One-sentence reason.]
> Create a tracked matter in `~/.claude/plugins/config/claude-for-legal/litigation-legal/matters/_log.yaml`? (default: [yes/no])

If user accepts: trigger `matter-intake` with fields pre-populated from the intake (counterparty, type, jurisdiction, `source: demand-letter`, initial theory, internal stakeholders). User reviews pre-filled fields and confirms.

If user declines: update intake `status: drafted` (later `sent` when user confirms). The record stays in `~/.claude/plugins/config/claude-for-legal/litigation-legal/demand-letters/` only.

## Versioning

Never overwrite a draft that has been sent. When revising after a send, write the next version number (e.g., `draft-v2.docx` after `draft-v1.docx`). The sent-version history is itself the record of what the counterparty received.
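
Exclusive-create mode is one way to enforce this at write time. The sketch is stricter than the rule, since it refuses to overwrite any existing version, sent or not; `write_draft` is a hypothetical helper and the payload bytes stand in for the output of the `docx` skill.

```python
import tempfile
from pathlib import Path


def write_draft(folder: Path, version: int, payload: bytes) -> Path:
    """Create draft-v[N].docx; mode "xb" raises FileExistsError if it already exists."""
    path = folder / f"draft-v{version}.docx"
    with path.open("xb") as handle:
        handle.write(payload)
    return path


with tempfile.TemporaryDirectory() as tmp:  # stand-in for the [slug] folder
    folder = Path(tmp)
    write_draft(folder, 1, b"sent version")
    try:
        write_draft(folder, 1, b"revision")
    except FileExistsError:
        write_draft(folder, 2, b"revision")
    names = sorted(p.name for p in folder.iterdir())
    first_version = (folder / "draft-v1.docx").read_bytes()

print(names)  # ['draft-v1.docx', 'draft-v2.docx']
```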

## What this skill does not do

- **Send the letter.** Drafting only. The user sends.
- **Research citations.** `[CITE:___]` placeholders stay as placeholders. If the user provided authorities in the intake, they're used; otherwise, blanks. Inventing cites is malpractice exposure.
- **Bypass the pre-draft gate silently.** When `--skip-gate` is used, the skill notes in the draft file that the gate was skipped and why.
- **Rewrite the intake.** If the intake is thin, send the user back to `demand-intake`. The draft is only as good as what it reads from.
- **Decide materiality.** The heuristic offers a default; the user's call is the record.
