---
name: demand-intake
description: Pre-drafting context gathering for a demand letter — parties, facts, basis, leverage, BATNA, and privilege filters — written to a structured intake.md the demand-draft skill reads. Use when the user wants to prep a demand letter, run intake before drafting, or capture context for a payment demand, breach/cure notice, cease-and-desist, employment separation, or preservation demand.
argument-hint: "[title] [--full]"
---

# /demand-intake

1. Load `~/.claude/plugins/config/claude-for-legal/litigation-legal/CLAUDE.md` → demand-letter practice, landscape, risk calibration.
2. Follow the workflow and reference below.
3. Run the adaptive intake (core 8 always; strategic block if material or `--full`).
4. Generate slug from title + counterparty + year-month.
5. Write `~/.claude/plugins/config/claude-for-legal/litigation-legal/demand-letters/[slug]/intake.md`.
6. Confirm with user: "Intake saved. Run `/litigation-legal:demand-draft [slug]` when ready."

---

# Demand Intake

## Purpose

The drafting is downstream. The value is in the pre-writing, which forces the questions a careless letter skips: leverage, BATNA, downside tolerance, privilege filters, and the actual audience. A demand letter sent without thinking those through is worse than no letter.

## Load context

- `~/.claude/plugins/config/claude-for-legal/litigation-legal/CLAUDE.md` → Demand-letter practice (insurance-tender timing, materiality threshold for matter creation, any seed-doc templates), landscape (counterparty type, repeat-adversary patterns), risk calibration (to pre-estimate materiality), house style. **Tone, compliance period, marking, signer are NOT practice-level defaults — they are set per matter in the `## Posture for this matter` step below.**

## Flags

- `--full` → run the complete intake regardless of the materiality heuristic (for counsel who want the full intake every time)
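
A minimal sketch of splitting the `[title] [--full]` arguments, assuming they arrive as one raw string and the title is unquoted. The function name `parse_args` and the sample title are hypothetical.

```python
from typing import Optional


def parse_args(raw: str) -> tuple[Optional[str], bool]:
    """Hypothetical helper: return (title, full) from the raw argument string."""
    # Assumption: whitespace-separated tokens, no quoting rules.
    tokens = raw.split()
    full = "--full" in tokens
    # Everything that is not the flag is treated as the title.
    title = " ".join(t for t in tokens if t != "--full")
    return (title or None), full


print(parse_args("Acme unpaid invoices --full"))  # ('Acme unpaid invoices', True)
```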

## The intake

### Posture for this matter (ask FIRST, before the core)

> **Posture for this matter.** Demand-letter tone and terms are case-by-case, not a practice default. Ask:
> - **Tone:** measured / assertive / aggressive? (depends on the relationship, the amount, and whether litigation is likely)
> - **Response window:** what's reasonable given the claim? (14 days is common for payment demands; 30 days for cure; 7 days for cease-and-desist — but the contract or protocol may set it)
> - **Marking:** does this need a "without prejudice" or "without prejudice save as to costs" marking? (settlement communications do; assertions of claim often don't; jurisdiction matters — ask if unsure)
> - **Signer:** you, the client, the GC, instructed solicitor/counsel?
>
> Don't assume. Read the prior demand correspondence in the matter file if there is any; it establishes the register.

Record the answers in the intake under a `## Posture` section before `## Parties`. These answers govern the rest of the intake and the downstream draft — do not fall back to a practice-level default if the user left any of them blank; ask again.
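
The "ask again, never default" rule can be sketched as a gap check over the four posture answers. The field names and `posture_gaps` are hypothetical; the tone values come from the prompt above.

```python
TONES = {"measured", "assertive", "aggressive"}
# Assumption: illustrative keys for the four posture answers.
POSTURE_FIELDS = ("tone", "response_window_days", "marking", "signer")


def posture_gaps(posture: dict) -> list[str]:
    """Hypothetical helper: list the posture fields that must be asked again."""
    gaps = []
    for field in POSTURE_FIELDS:
        value = posture.get(field)
        if value is None or value == "":
            gaps.append(field)  # blank: re-ask, do not substitute a default
        elif field == "tone" and value not in TONES:
            gaps.append(field)  # tone outside the three offered options
    return gaps


answers = {"tone": "measured", "response_window_days": 14, "marking": "none"}
print(posture_gaps(answers))  # ['signer']
```

An explicit `none` for marking counts as an answer; only a blank or an unrecognized tone triggers a re-ask.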

### Core — always asked (8 questions)

**1. Demand type**
`payment | breach-cure | cease-desist | employment-separation | preservation | other`

**2. Parties**
- **Sender:** our company (and any specific entity if multi-entity)
- **Recipient:** counterparty — name, entity, address
- **Recipient audience:** who actually reads (GC? CEO? individual? in-house legal?)
- **Relationship:** `customer | vendor | ex-employee | competitor | third-party | other`

**3. Triggering event**
- What happened and when (dates drive the statute of limitations and notice periods)
- Evidence available (contracts, emails, records, witnesses)

*Seed doc opportunity: "If you can share the underlying contract, correspondence, or evidence, the draft will be materially sharper. Paths work."*

**4. Legal / contractual basis**
- Which provisions — specific contract sections if applicable
- Governing law (jurisdiction, choice-of-law clause)
- Statutes or rules relied on (placeholders OK — the draft will flag `[CITE:___]` anyway)

**5. Desired outcome**
- Specific asks. Not "resolution" — payment of $X by date Y; cessation of specific activity Z; cure within N days; return of specific property.
- If multiple asks, order them (primary vs. fallback)
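
One way to keep asks specific and ordered is to require an action, a date, and a rank for each. A sketch, assuming the lowest rank is the primary ask; `Ask`, `format_asks`, and the sample amounts and dates are hypothetical.

```python
from dataclasses import dataclass
from datetime import date


@dataclass(frozen=True)
class Ask:
    """Hypothetical record for one specific ask."""
    action: str   # concrete act, not "resolution"
    due: date     # date by which it must happen
    rank: int     # assumption: lowest rank is the primary ask


def format_asks(asks: list[Ask]) -> list[str]:
    """Return the asks in priority order, labeled primary or fallback."""
    lines = []
    for i, ask in enumerate(sorted(asks, key=lambda a: a.rank)):
        label = "Primary" if i == 0 else "Fallback"
        lines.append(f"{label}: {ask.action} by {ask.due.isoformat()}")
    return lines


# Illustrative values only.
asks = [
    Ask("sign a payment plan", date(2025, 3, 24), rank=2),
    Ask("pay $48,000", date(2025, 3, 17), rank=1),
]
print(format_asks(asks)[0])  # Primary: pay $48,000 by 2025-03-17
```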

**6. Deadlines**
- External deadline driving this (statute of limitations, ongoing harm window, business event)
- Demand compliance deadline — how long we give the recipient. Use the response window captured in `## Posture for this matter` above; do not fall back to a practice-level default.
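
The two deadlines interact: a response window that runs past the external deadline leaves no room to act on a refusal. A minimal sketch, assuming calendar days counted from the send date (a contract may instead count business days or run from receipt); `compliance_deadline` and the dates are hypothetical.

```python
from datetime import date, timedelta
from typing import Optional


def compliance_deadline(
    send_date: date, window_days: int, external: Optional[date] = None
) -> tuple[date, bool]:
    """Hypothetical helper: return (deadline, collides_with_external)."""
    # Assumption: calendar days from the send date.
    deadline = send_date + timedelta(days=window_days)
    # Flag when the window ends on or after the external deadline.
    collides = external is not None and deadline >= external
    return deadline, collides


due, collides = compliance_deadline(date(2025, 3, 3), 14, external=date(2025, 3, 10))
print(due, collides)  # 2025-03-17 True
```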

**7. Prior outreach**
- Has this been raised informally? When, by whom, in what form?
- Any response so far?
- Why is escalation to a demand letter happening now?

**8. Distribution**
- Delivery method (ask; no practice-level default)
- Signer — captured in `## Posture for this matter` above
- Copies — internal stakeholders, insurance carrier (if tendering pre-demand per practice-level tender-timing rule), counsel

### Strategic — asked if material, or if `--full`

Materiality heuristic: ask the strategic block if any of the following are true.

- Demand type is `cease-desist`, `breach-cure`, `employment-separation`, or `preservation`
- Desired outcome dollar value ≥ the medium-severity band from `~/.claude/plugins/config/claude-for-legal/litigation-legal/CLAUDE.md` risk calibration
- Counterparty is a customer, competitor, or frequent adversary per `~/.claude/plugins/config/claude-for-legal/litigation-legal/CLAUDE.md` landscape
- User ran with `--full`
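
The four triggers above can be sketched as a function that returns every reason that fired, so the reasoning can be carried into the materiality assessment. The parameter names are hypothetical, and `medium_band_floor` is assumed to be the lower bound of the medium-severity band read from the risk calibration.

```python
from typing import Optional

STRATEGIC_TYPES = {"cease-desist", "breach-cure", "employment-separation", "preservation"}
STRATEGIC_RELATIONSHIPS = {"customer", "competitor"}


def strategic_triggers(
    demand_type: str,
    amount: Optional[float],       # None when the ask has no dollar value
    medium_band_floor: float,      # assumption: lower bound of the medium band
    relationship: str,
    frequent_adversary: bool = False,
    full: bool = False,
) -> list[str]:
    """Hypothetical helper: any non-empty result means ask the strategic block."""
    reasons = []
    if demand_type in STRATEGIC_TYPES:
        reasons.append("demand type")
    if amount is not None and amount >= medium_band_floor:
        reasons.append("dollar value")
    if relationship in STRATEGIC_RELATIONSHIPS or frequent_adversary:
        reasons.append("counterparty")
    if full:
        reasons.append("--full")
    return reasons


# Illustrative numbers only; the real band comes from CLAUDE.md.
print(strategic_triggers("payment", 60_000, 50_000, "vendor"))  # ['dollar value']
```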

**Explicit skip option.** When the strategic block is triggered, the user can decline to answer it. Ask plainly:

> This is a material demand by the heuristic. The strategic block (leverage, BATNA, tone, privilege filters) is where most of the pre-writing value lives. Skipping it produces a thinner draft.
> - **Answer now** — walk the strategic block (5-7 min)
> - **Answer partial** — walk the subset you feel prepared for
> - **Skip** — proceed to draft with only the core block; I'll flag `strategic_block: skipped` in the intake

If the user chooses Skip, the intake file records it:

```yaml
strategic_block: skipped        # answered | partial | skipped
skipped_reason: string | null   # captured if user provided one
```

The draft skill honors the skip: the pre-draft gate runs regardless, but sections that depend on strategic-block answers get `[SME VERIFY: leverage/tone/privilege not captured in intake]` markers. The `/litigation-legal:demand-draft` command also asks a second time whether the user wants to complete the strategic block before drafting.
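
A sketch of how the `strategic_block` value and the marker could be derived from whatever was answered. The keys for questions 9 to 14 and both function names are hypothetical. The draft skill flags sections that depend on a skipped strategic question whether the block is `skipped` or `partial`.

```python
MARKER = "[SME VERIFY: leverage/tone/privilege not captured in intake]"
# Illustrative keys for strategic questions 9 to 14.
STRATEGIC_KEYS = (
    "leverage_batna", "downside_tolerance", "tone_posture",
    "settlement_posture", "privilege_filters", "admission_risk",
)


def strategic_status(answers: dict) -> str:
    """Hypothetical helper: answered, partial, or skipped."""
    filled = sum(1 for key in STRATEGIC_KEYS if answers.get(key))
    if filled == len(STRATEGIC_KEYS):
        return "answered"
    return "partial" if filled else "skipped"


def section_text(answers: dict, key: str) -> str:
    """Return the captured answer, or the marker when it is missing."""
    # Gaps in a partial answer are flagged too, not only a full skip.
    return answers.get(key) or MARKER


partial = {"leverage_batna": "prepared to litigate"}
print(strategic_status(partial))  # partial
```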

**9. Leverage and BATNA**
- What gives us negotiating power (contractual rights, factual leverage, reputational, commercial)
- What if they refuse — are we prepared to litigate? Go public? Accept a smaller outcome?
- Their likely BATNA — what's their best alternative? (If they don't think we'll sue, the demand is weak.)

**10. Downside tolerance**
- Reputational exposure if this becomes public
- Precedent risk — does this letter set a pattern that affects other matters?
- Regulatory / disclosure implications (is this the kind of dispute that becomes a 10-Q item?)
- Insurance implications: does sending before tendering to the carrier put coverage at risk?

**11. Tone posture**
- Already captured in `## Posture for this matter` above. Here, probe the trade-off if the user chose a stronger or weaker tone than the facts seem to warrant.
- Worth naming explicitly: aggressive tone burns the relationship. If you want to keep the business relationship but need to protect the legal position, `measured` is usually the right call.

**12. Settlement-communication posture**
- Research the settlement-communication protections applicable in the forum (FRE 408 in federal court, the state equivalent otherwise). Is this letter a settlement communication that should be protected, or an assertion of rights that shouldn't be?
- If protected: the draft will include the settlement-communication marker and will be structured so the substance (a discussion of compromise) — not just the label — supports the posture.
- Protection attaches from conduct and context, not merely from labeling. The marker is a belt-and-suspenders choice.

**13. Privilege filters**
- What's in our internal analysis that must NOT appear in the letter? (Facts we haven't verified, our doubts about our case, strategic reasoning, prior settlement discussions)
- A single badly-worded sentence can waive privilege on related analysis. Be explicit about what stays out.

**14. Admission and accord-and-satisfaction risk**
- Anything in the letter that the counterparty could later characterize as an admission of fact or liability?
- Could this demand, or accepting a payment made in response to it, inadvertently satisfy (or purport to accept satisfaction of) a separate claim? (Accord and satisfaction: cashing a check marked "payment in full" can discharge a disputed debt.)

## Writing the intake

### Slug

`[type]-[counterparty-short]-[yyyy-mm]`. Confirm uniqueness in `~/.claude/plugins/config/claude-for-legal/litigation-legal/demand-letters/`.
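
A minimal sketch of building the slug and checking it against existing folders. The function names and the counterparty name are hypothetical.

```python
import re
from datetime import date
from pathlib import Path


def make_slug(demand_type: str, counterparty_short: str, opened: date) -> str:
    """Hypothetical helper: [type]-[counterparty-short]-[yyyy-mm]."""
    # Lowercase and hyphenated, like the example slug payment-acme-2026-04.
    short = re.sub(r"[^a-z0-9]+", "-", counterparty_short.lower()).strip("-")
    return f"{demand_type}-{short}-{opened:%Y-%m}"


def slug_is_unique(slug: str, root: Path) -> bool:
    """Return True if no folder already uses the slug."""
    return not (root / slug).exists()


print(make_slug("payment", "Acme", date(2025, 3, 3)))
# payment-acme-2025-03
```

Here `root` would be the `demand-letters/` directory, expanded with `Path.expanduser()`.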

### `~/.claude/plugins/config/claude-for-legal/litigation-legal/demand-letters/[slug]/intake.md`

```markdown
[WORK-PRODUCT HEADER — per plugin config ## Outputs — differs by role; see `## Who's using this`]

# Demand Intake: [title]

**Slug:** [slug]
**Demand type:** [type]
**Drafted by:** [counsel]
**Opened:** [YYYY-MM-DD]
**Status:** intake | ready-to-draft | drafted | sent | closed
**Strategic block:** answered | partial | skipped
**Skipped reason:** [if applicable]

---

## Posture

- **Tone:** [measured / assertive / aggressive — with one-line rationale tied to the relationship and the amount]
- **Response window:** [N days — tied to the claim / contract / protocol]
- **Marking:** [none / without prejudice / without prejudice save as to costs / other — with rationale]
- **Signer:** [name / role — you / client / GC / instructed counsel]

*This is the per-matter posture captured at intake. The draft skill reads from here.*

---

## Parties

- **Sender:** [our entity]
- **Recipient:** [counterparty, entity, address]
- **Recipient audience:** [who reads]
- **Relationship:** [type]

## Triggering event

[What happened, when, evidence]

## Legal / contractual basis

[Provisions, governing law, statutes]

## Desired outcome

[Specific asks in priority order]

## Deadlines

- **External:** [SoL, ongoing harm window]
- **Compliance:** [how long we give them]

## Prior outreach

[History, most recent first]

## Distribution

- **Delivery:** [method]
- **Signer:** [name/role]
- **Copies:** [list]

---

## Strategic (if applicable)

### Leverage & BATNA

[Our power, their likely response]

### Downside tolerance

[Reputational, precedent, regulatory, insurance]

### Tone posture

[relationship-preserving / measured / scorched-earth — with rationale]

### Settlement-communication posture

[Protected or not in the forum — with reasoning. Cite primary source per the applicable rule (FRE 408 or state equivalent).]

### Privilege filters

[What CANNOT appear in the draft]

### Admission / accord-and-satisfaction risk

[Specific risks flagged]

---

## Seed documents

| Doc | Path |
|---|---|
| [underlying contract] | [path or "not shared"] |
| [prior correspondence] | [path or "not shared"] |
| [evidence] | [path or "not shared"] |

---

## Materiality assessment

**Auto-heuristic says:** [material / immaterial — with reasoning]
**User call:** [material / immaterial / TBD at post-send]
```
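
A sketch of filling the template's metadata lines and saving the file, assuming the enumerated fields should be validated and an existing slug folder should never be overwritten. `render_meta`, `write_intake`, and the dictionary keys are hypothetical.

```python
from pathlib import Path

STATUSES = {"intake", "ready-to-draft", "drafted", "sent", "closed"}
STRATEGIC_STATES = {"answered", "partial", "skipped"}


def render_meta(meta: dict) -> str:
    """Hypothetical helper: render the title and metadata lines."""
    if meta["status"] not in STATUSES:
        raise ValueError(f"unknown status: {meta['status']}")
    if meta["strategic_block"] not in STRATEGIC_STATES:
        raise ValueError(f"unknown strategic state: {meta['strategic_block']}")
    lines = [
        f"# Demand Intake: {meta['title']}",
        "",
        f"**Slug:** {meta['slug']}",
        f"**Demand type:** {meta['type']}",
        f"**Drafted by:** {meta['counsel']}",
        f"**Opened:** {meta['opened']}",
        f"**Status:** {meta['status']}",
        f"**Strategic block:** {meta['strategic_block']}",
    ]
    if meta.get("skipped_reason"):  # only when the user gave one
        lines.append(f"**Skipped reason:** {meta['skipped_reason']}")
    return "\n".join(lines) + "\n"


def write_intake(root: Path, slug: str, text: str) -> Path:
    """Write [slug]/intake.md under root, after the user has confirmed."""
    folder = root / slug
    # Assumption: never overwrite; mkdir raises FileExistsError if the slug exists.
    folder.mkdir(parents=True)
    path = folder / "intake.md"
    path.write_text(text, encoding="utf-8")
    return path
```

The work-product header and the remaining sections would be assembled around this block before writing.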

## Confirm before writing

Show the user the draft intake. Flag anything thin:

> Here's the intake. I notice [thin spots]. Before I save, anything to add?
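
A rough first pass at finding thin spots, assuming "thin" means a section that is empty or still holds a bracketed template placeholder. `thin_spots` is hypothetical, and it cannot catch an answer that is present but vague.

```python
import re

# Bracketed text, excluding [CITE:...] placeholders and markdown links.
PLACEHOLDER = re.compile(r"\[(?!CITE:)[^\]]+\](?!\()")


def thin_spots(intake_md: str) -> list[str]:
    """Hypothetical helper: list level-2 sections that look unfinished."""
    # Splitting on a capture group yields [preamble, heading, body, heading, ...].
    parts = re.split(r"^## (.+)$", intake_md, flags=re.MULTILINE)
    flagged = []
    for heading, body in zip(parts[1::2], parts[2::2]):
        text = body.replace("---", "").strip()  # ignore horizontal rules
        # Assumption: empty or placeholder-bearing sections count as thin.
        if not text or PLACEHOLDER.search(text):
            flagged.append(heading.strip())
    return flagged


draft = (
    "## Parties\n- **Sender:** Example Co\n\n"
    "## Prior outreach\n[History, most recent first]\n\n"
    "## Deadlines\n"
)
print(thin_spots(draft))  # ['Prior outreach', 'Deadlines']
```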

## Handoff to drafting

End with:
> Intake saved. When ready: `/litigation-legal:demand-draft [slug]`

## Close with the next-steps decision tree

End with the next-steps decision tree per CLAUDE.md `## Outputs`. Customize the options to what this skill just produced — the five default branches (draft the X, escalate, get more facts, watch and wait, something else) are a starting point, not a lock-in. The tree is the output; the lawyer picks.

## What this skill does not do

- Draft the letter. That's `demand-draft` — the two steps are intentionally separate so counsel can pause for business input, outside counsel consult, or insurance tender before drafting.
- Decide whether to send the letter. Some intake sessions end with "actually, don't send — let's negotiate directly." That's a valid outcome; the intake record still has value.
- Run the conflicts check. If the counterparty is a customer or known entity, flag that this should clear conflicts (per `~/.claude/plugins/config/claude-for-legal/litigation-legal/CLAUDE.md`) before sending — but the check itself lives in the matter-intake workflow or outside this skill.
