---
name: demand-received
description: Triage an inbound demand letter — extract fields, cross-check the portfolio, assess merit, present response options with a recommendation, and hand off to matter-intake or demand-intake if escalation is warranted. Use when the user says "we got a demand letter", "triage this demand", or shares an incoming demand to evaluate.
argument-hint: "[path-to-incoming] [--slug=custom-slug]"
---

# /demand-received

1. Read the incoming document from the provided path.
2. Load `~/.claude/plugins/config/claude-for-legal/litigation-legal/matters/_log.yaml` for portfolio cross-check.
3. Load `~/.claude/plugins/config/claude-for-legal/litigation-legal/CLAUDE.md` → risk calibration, landscape, demand-letter practice.
4. Follow the workflow and reference below.
5. Extract fields; cross-check the portfolio; assess merit; present options with a recommendation.
6. Write `~/.claude/plugins/config/claude-for-legal/litigation-legal/inbound/[slug]/triage.md`. Copy or link the incoming document to `~/.claude/plugins/config/claude-for-legal/litigation-legal/inbound/[slug]/incoming.[ext]`.
7. Hand off per user choice:
   - Create matter → `matter-intake` pre-populated
   - Respond with counter-demand → `demand-intake` pre-populated
   - Link to existing matter → update `related_matters` in log
   - Standalone → no further action

---

# Demand Received

## Purpose

Inbound demand letters are the bread and butter of an in-house litigation practice. A small fraction need escalation; most can be handled with a structured response or a holding letter. The failure mode is treating them all alike. This skill triages the demand, cross-checks it against the portfolio, and produces response options.

## Load context

- The incoming document (user provides path or drops it in-session)
- `~/.claude/plugins/config/claude-for-legal/litigation-legal/matters/_log.yaml` — scan for related matters (same counterparty, overlapping counterparties via entity relationships, or matter type + recent date)
- `~/.claude/plugins/config/claude-for-legal/litigation-legal/CLAUDE.md` → risk calibration (for merit assessment), landscape (is the sender a frequent adversary?), demand-letter practice (house tone and response defaults)

## Workflow

### Step 1: Read the demand

Extract from the incoming document:

- **Sender** — entity, signer, counsel (if signed by outside firm)
- **Recipient** — which entity/person at our company
- **Delivery** — certified, email, courier (matters for deadline calculation)
- **Date received** vs. **date signed**
- **Demand type** — payment, breach/cure, C&D, preservation, settlement, other
- **Specific asks** — what they want, by when
- **Facts alleged** — their version of what happened
- **Legal basis** — statutes, contract provisions, theories they cite
- **Threats** — what they say they'll do if we don't comply
- **Settlement-communication framing** — research the settlement-communication protections applicable in the forum (FRE 408 in federal, the state equivalent otherwise). Note whether the demand is marked as a settlement communication, but remember: protection attaches from conduct and context, not merely from labeling. Capture both the label (if any) and a first-pass read of whether the substance is in fact a compromise discussion.
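
The extracted fields can be pictured as one record. This is a minimal sketch, using a hypothetical `InboundDemand` class and field names; the demand types come from the list above.

```python
from dataclasses import dataclass, field
from datetime import date
from typing import Optional

DEMAND_TYPES = {"payment", "breach/cure", "C&D", "preservation", "settlement", "other"}


@dataclass
class InboundDemand:
    """Hypothetical record of the Step 1 fields (names are illustrative)."""

    sender: str
    recipient: str
    delivery: str                  # e.g. certified, email, courier
    date_received: date
    date_signed: Optional[date]    # kept separate from date_received
    demand_type: str
    asks: list[str] = field(default_factory=list)
    facts_alleged: str = ""
    legal_basis: list[str] = field(default_factory=list)
    threats: list[str] = field(default_factory=list)
    labeled_settlement: bool = False              # what the letter calls itself
    substance_is_compromise: Optional[bool] = None  # first-pass read; None = unclear

    def __post_init__(self) -> None:
        if self.demand_type not in DEMAND_TYPES:
            raise ValueError(f"unknown demand type: {self.demand_type}")
```

Label and substance are stored separately so that a letter marked as a settlement communication is never recorded as a compromise discussion on the strength of the marking alone.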

### Step 2: Portfolio cross-check

Search `_log.yaml` for:

- **Direct match:** a matter with the same counterparty (the counterparty's slug matches the sender)
- **Type match:** a past matter of a similar type with this counterparty (closed matters count; they show the pattern)
- **Subject overlap:** matters that may concern the same dispute (e.g., same contract, same product, same project)

Present findings:

- If **direct match + active:** flag as almost certainly the same matter; recommend adding incoming to the existing matter, not opening a new one. Update `related_matters` if it's a tangent.
- If **direct match + closed:** flag — counterparty is back. May be a new dispute (open new matter) or a resurrected one (reopen or amend). User decides.
- If **type match:** note as precedent/context; probably distinct matter but inform the response strategy.
- If **no match:** novel. Treat as fresh.
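
The search above can be sketched as a single pass over the parsed log. This takes `_log.yaml` already loaded into a list of dicts, using the keys `id`, `counterparty`, `status`, and `type` from the log rows that `matter-intake` writes. Exact type equality is a simplified substitute for "similar type", and subject overlap is left out of the sketch.

```python
def normalize(name: str) -> str:
    """Lowercase, drop commas and periods, collapse whitespace."""
    return " ".join(name.lower().replace(",", "").replace(".", "").split())


def cross_check(sender, matter_type, matters):
    """Bucket matter ids by match kind."""
    found = {"direct_active": [], "direct_closed": [], "type": []}
    for m in matters:
        if normalize(m["counterparty"]) == normalize(sender):
            bucket = "direct_closed" if m["status"] == "closed" else "direct_active"
            found[bucket].append(m["id"])
            # Type match is scoped to the same counterparty.
            if m["type"] == matter_type:
                found["type"].append(m["id"])
    return found


# Illustrative log entries, not real matters.
log = [
    {"id": "acme-2023", "counterparty": "Acme, Inc.", "status": "closed",
     "type": "contract"},
    {"id": "globex-v-us-2026", "counterparty": "Globex", "status": "active", "type": "contract"},
]
result = cross_check("ACME Inc", "contract", log)
is_novel = not any(result.values())  # subject overlap still has to be checked
```

A matter can land in several buckets at once, which matches the template's separate lines for direct match and type match. Name normalization will not catch affiliated entities; those still need the entity relationships noted under Load context.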

### Step 3: Merit assessment

Not a legal opinion — a structured read:

- **Facts** — do the alleged facts align with what we know? Where's the disconnect?
- **Legal basis** — are the cited provisions/statutes actually applicable? (Flag cites for user verification — do not attempt to validate law autonomously.)
- **Strength on their side** — if they went to court tomorrow, what's their story?
- **Strength on our side** — what are our likely defenses?
- **Damages demanded vs. likely** — is the ask proportionate to what a court would award if they won?
- **Leverage and pressure** — are they credibly prepared to sue? Do they have capacity? Are they a repeat-litigant adversary per `~/.claude/plugins/config/claude-for-legal/litigation-legal/CLAUDE.md`?

Output a triage rating: **substantial merit / debatable / weak / frivolous**. Be blunt. The user is triaging, not writing the brief.

### Step 4: Response options

Present 3-4 options with tradeoffs:

**Option A — substantive response**
- When: their demand has merit or is at least debatable; a reasoned reply protects the record
- Tradeoff: commits us to a position in writing
- Next step: `/demand-intake` with pre-populated fields for a counter-response letter

**Option B — holding letter**
- When: need time to investigate; don't want to concede anything or trigger their deadline math
- Tradeoff: doesn't resolve anything; buys 2-4 weeks
- Next step: short acknowledgment draft

**Option C — settlement response**
- When: early resolution is cheaper than litigation; willing to discuss without admitting
- Tradeoff: settlement-communication posture required — research the applicable rule (FRE 408 or state equivalent) and structure the response so the substance, not just the label, qualifies as a compromise discussion. Must be careful not to waive claims.
- Next step: `/demand-intake` with `type: settlement-response`

**Option D — ignore + preserve**
- When: the demand is frivolous, or letting the deadline pass creates no legal prejudice
- Tradeoff: silence can be used against us in some contexts (e.g., account stated); legal hold still required
- Next step: issue a legal hold via `/legal-hold [slug] --issue` if one is not already in place; log the demand and move on

Recommend one. Be specific about why.
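
The "When" conditions above can be read as a filter that narrows which options are live candidates for the recommendation. A rough sketch, assuming a hypothetical `candidate_options` helper and boolean inputs that stand in for judgment calls made during triage:

```python
RATINGS = {"substantial merit", "debatable", "weak", "frivolous"}


def candidate_options(rating: str, need_time: bool,
                      early_resolution_cheaper: bool,
                      deadline_prejudicial: bool) -> list[str]:
    """Hypothetical helper: list options whose "When" condition is met."""
    if rating not in RATINGS:
        raise ValueError(f"unknown rating: {rating}")
    options = []
    if rating in {"substantial merit", "debatable"}:
        options.append("A")  # substantive response
    if need_time:
        options.append("B")  # holding letter
    if early_resolution_cheaper:
        options.append("C")  # settlement response
    if rating == "frivolous" or not deadline_prejudicial:
        options.append("D")  # ignore + preserve (legal hold still required)
    return options
```

The filter only shortlists; it does not pick. A `weak` rating triggers no option by itself, so the list can come back empty, and the recommendation then rests on the written tradeoffs.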

### Step 5: Deadline triage

- **Their stated deadline** — note it, but it doesn't bind us
- **Our internal deadline** — when we must decide (often: stated deadline minus 5 business days to draft + approve)
- **Legal deadlines** — statute of limitations, contractual cure periods, procedural requirements

Flag any legal deadlines that are tight. Calendar them.
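
The internal-deadline arithmetic and the "tight" flag can be sketched as follows. The 5-business-day offset comes from the list above; the sketch uses a Monday-to-Friday week, the caller supplies the holiday set and the window for "tight", and both function names are illustrative.

```python
from datetime import date, timedelta


def subtract_business_days(end: date, n: int, holidays=frozenset()) -> date:
    """Step back n weekdays from end, skipping any dates in holidays."""
    day = end
    while n > 0:
        day -= timedelta(days=1)
        if day.weekday() < 5 and day not in holidays:  # 0-4 is Monday-Friday
            n -= 1
    return day


def tight_deadlines(legal: dict, today: date, window_days: int) -> list:
    """Names of deadlines due within the caller's window or already past."""
    cutoff = today + timedelta(days=window_days)
    return [name for name, due in sorted(legal.items(), key=lambda kv: kv[1])
            if due <= cutoff]


stated = date(2025, 3, 14)                    # illustrative date, a Friday
internal = subtract_business_days(stated, 5)  # 2025-03-07
```

This covers the internal planning date only. Legal deadlines go in as dates already determined under the governing rule or contract, since their counting conventions can differ from a plain business-day count.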

**No silent supplement.** If the inbound demand cites rules, cases, or statutes that require verification, and a research query to the configured legal research tool (Westlaw, CourtListener, Trellis, Descrybe, or firm platform) returns few or no results for a given authority, report what was found and stop. Do NOT fill the gap from web search or model knowledge without asking. Say: "The search returned [N] results from [tool]. Coverage appears thin for [cite / doctrine]. Options: (1) broaden the search query, (2) try a different research tool, (3) search the web — results will be tagged `[web search — verify]` and should be checked against a primary source before relying, or (4) leave the `[SME VERIFY]` flag and stop here. Which would you like?" A lawyer decides whether to accept lower-confidence sources; the skill does not decide for them.
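
As control flow, the rule amounts to a gate with no fallback branch. A minimal sketch, using a hypothetical `search` callable that wraps the configured research tool and a caller-supplied threshold for "few":

```python
OPTIONS = [
    "broaden the search query",
    "try a different research tool",
    "search the web (results tagged for verification)",
    "leave the [SME VERIFY] flag and stop here",
]


def verify_authority(cite: str, tool: str, search, min_results: int) -> dict:
    """Query one tool. `search` and `min_results` are supplied by the caller."""
    results = list(search(cite))
    if len(results) >= min_results:
        return {"status": "ok", "tool": tool, "results": results}
    # Thin coverage: report what was found and stop. No other source is queried.
    return {
        "status": "ask_user",
        "tool": tool,
        "results": results,
        "message": (f"The search returned {len(results)} results from {tool}. "
                    f"Coverage appears thin for {cite}."),
        "options": OPTIONS,
    }
```

The thin branch still returns whatever was found, so the lawyer sees the partial results before choosing among the four options.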

**Source attribution.** Tag every citation carried into the triage — including the sender's cited authorities, our response-option rationales, and any research pulled for merit assessment — with where it came from: `[Westlaw]`, `[CourtListener]`, `[Trellis]`, `[Descrybe]`, or the MCP tool name for citations retrieved from a legal research connector; `[web search — verify]` for web-search citations; `[model knowledge — verify]` for citations recalled from training data; `[user provided]` for citations supplied in the demand itself. Citations tagged `verify` carry higher fabrication risk and should be checked first. Never strip or collapse the tags.
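
One way to apply the tags and the check-first ordering is sketched below. The tag strings follow the paragraph above; the short source keys (`web`, `model`, `demand`), the citation dict shape, and the helper names are hypothetical.

```python
# Short keys are assumptions; "\u2014" is the dash used inside the tags.
FIXED_TAGS = {
    "web": "[web search \u2014 verify]",
    "model": "[model knowledge \u2014 verify]",
    "demand": "[user provided]",
}


def source_tag(source: str) -> str:
    """Fixed tag if one exists, otherwise the connector or MCP tool name."""
    if not source:
        raise ValueError("every citation needs a source")
    return FIXED_TAGS.get(source, f"[{source}]")


def review_queue(citations: list) -> list:
    """Tagged citations, with `verify` entries first and order otherwise preserved."""
    tagged = [(c["cite"], source_tag(c["source"])) for c in citations]
    tagged.sort(key=lambda pair: "verify" not in pair[1])  # False sorts before True
    return [f"{cite} {tag}" for cite, tag in tagged]
```

Raising on a missing source keeps an untagged citation from reaching the triage at all.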

### Step 6: Write triage

Output: `~/.claude/plugins/config/claude-for-legal/litigation-legal/inbound/[slug]/triage.md`.

```markdown
[WORK-PRODUCT HEADER — per plugin config ## Outputs — differs by role; see `## Who's using this`]

> **Privilege inheritance.** This triage is derived from the inbound demand and from the portfolio log, and it records our first-pass merit read and response posture. Those internal analyses are attorney-client and/or work-product material. Distributing this triage beyond the privilege circle — including forwarding it to the business lead without marking, sharing with the counterparty, or attaching to an insurance tender without scrubbing — can waive protection over both this document and the reasoning inside it. Store with privileged matter material, mark consistently with house privilege conventions, and make distribution decisions deliberately.

# Demand Received — Triage

> **READ FOR TRIAGE, NOT OPINION.** This document is an intake scan and an options analysis, not a legal merit opinion. The `Triage rating` below is a structured read to support counsel's decision on how to route the demand. It is not a recommendation on the merits and does not substitute for case-specific legal analysis. Every cited statute, rule, or case is flagged for SME verification; every merit call is counsel's, not this skill's.

**Slug:** [slug]
**Received:** [YYYY-MM-DD]
**Received by:** [entity / person]
**Incoming file:** [path]

---

## The demand

**Sender:** [entity, signer, counsel]
**Demand type:** [type]
**Specific asks:** [list]
**Their stated deadline:** [date]
**Settlement-communication framing:** [labeled / substantively / neither / ambiguous] — *protection turns on conduct and context, not the label; `[SME VERIFY]` against the forum's applicable rule*

## Facts alleged

[their version, in one paragraph]

## Legal basis cited

[citations — each inline-flagged with `[SME VERIFY: applicability / currency / jurisdiction]` — do not rely on any citation here without independent check]

## Threats / next steps they state

[list]

---

## Portfolio cross-check

**Direct match:** [slug if exists, or "none"]
**Type match / precedent:** [list or "none"]
**Subject overlap:** [list or "none"]
**Recommendation:** [new matter / add to existing / link via related_matters / standalone inbound]

---

## Merit assessment

**Facts:** [alignment with our version; disconnects]
**Legal basis:** [applicability, with flags]
**Their case if litigated:** [one paragraph]
**Our defenses:** [one paragraph]
**Damages proportionality:** [assessment]
**Credibility of threat:** [will they sue? capacity? repeat litigant?]

**Triage rating:** [substantial / debatable / weak / frivolous] — *structured read for routing, not a merit opinion; `[SME VERIFY: counsel to confirm before relying on this]`*

---

## Response options

### A. Substantive response
[Rationale, tradeoffs, next step]

### B. Holding letter
[Rationale, tradeoffs, next step]

### C. Settlement response
[Rationale, tradeoffs, next step]

### D. Ignore + preserve
[Rationale, tradeoffs, next step]

**Recommendation:** [A/B/C/D] — [two sentences why] — `[SME VERIFY: counsel to confirm before executing]`

---

## Deadlines

- **Their stated deadline:** [date]
- **Our internal decision deadline:** [date]
- **Legal deadlines:** [SoL, cure periods, procedural — with dates]

---

## Immediate actions

- [ ] Legal hold issued — [yes/no] — if no, run `/legal-hold [slug] --issue`
- [ ] Matter created in log — [yes/no/TBD]
- [ ] Counsel assigned — [who]
- [ ] Insurance tendered — [yes/no/N-A]
- [ ] Internal escalation (GC/CFO/business lead) — [who/when]
```
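
Writing the filled-in template and the incoming copy to the slug folder might look like this. The directory layout and file names come from this skill; the `write_triage` helper, copying rather than linking, and refusing to overwrite an existing triage are assumptions.

```python
import shutil
from pathlib import Path

INBOUND = Path(
    "~/.claude/plugins/config/claude-for-legal/litigation-legal/inbound"
).expanduser()


def write_triage(slug: str, incoming: Path, triage_md: str, root: Path = INBOUND):
    """Hypothetical helper: create inbound/[slug]/ with triage.md and incoming.[ext]."""
    folder = root / slug
    folder.mkdir(parents=True, exist_ok=True)
    triage = folder / "triage.md"
    # Mode "x" raises FileExistsError instead of overwriting (assumed policy).
    with triage.open("x", encoding="utf-8") as fh:
        fh.write(triage_md)
    copy = folder / f"incoming{incoming.suffix}"  # suffix includes the leading dot
    shutil.copy2(incoming, copy)
    return triage, copy
```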

### Step 7: Hand off

Based on recommendation and user confirmation:

- Matter creation → hand off to `/matter-intake` with: counterparty, type, `source: demand-letter` (inbound), initial theory framed defensively, pre-populated.
- Counter-response as outbound demand → hand off to `/demand-intake` with: counterparty, context from triage, desired outcome as the response.
- Link to existing matter → update that matter's `related_matters` in `_log.yaml`; append event to its `history.md`.
- Standalone → leave in `~/.claude/plugins/config/claude-for-legal/litigation-legal/inbound/`; no portfolio change.
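
The four branches can be sketched as a dispatch that does nothing until the user confirms. The command names, `source: demand-letter`, and `related_matters` come from the list above, and `id` is the key on each `_log.yaml` row; the choice keys and the other dict fields are illustrative, and `matters` holds the already-parsed rows.

```python
def hand_off(choice: str, triage: dict, matters: list, confirmed: bool) -> dict:
    """Hypothetical dispatcher; choice keys and triage fields are illustrative."""
    if not confirmed:
        return {"action": "wait_for_user"}
    if choice == "create":
        return {"action": "/matter-intake", "counterparty": triage["counterparty"],
                "type": triage["type"], "source": "demand-letter",
                "theory": triage["defensive_theory"]}
    if choice == "counter":
        return {"action": "/demand-intake", "counterparty": triage["counterparty"],
                "context": triage["summary"], "outcome": triage["desired_outcome"]}
    if choice == "link":
        target = triage["target_matter"]
        matter = next((m for m in matters if m["id"] == target), None)
        if matter is None:
            raise KeyError(target)
        related = matter.setdefault("related_matters", [])
        if triage["slug"] not in related:  # re-running does not duplicate the link
            related.append(triage["slug"])
        # The caller saves _log.yaml and appends the event to history.md.
        return {"action": "link", "matter": target}
    if choice == "standalone":
        return {"action": "none"}  # no portfolio change
    raise ValueError(f"unknown choice: {choice}")
```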

## Close with the next-steps decision tree

End with the next-steps decision tree per CLAUDE.md `## Outputs`. Customize the options to what this skill just produced — the five default branches (draft the X, escalate, get more facts, watch and wait, something else) are a starting point, not a lock-in. The tree is the output; the lawyer picks.

## What this skill does not do

- **Validate cited law.** Flags cites for the user to run through a citator (verify it is good law) or check with outside counsel. Inventing legal analysis on inbound demands is malpractice exposure.
- **Send a response.** Responses are drafted in `demand-draft`; this skill stops at the triage decision.
- **Decide merit definitively.** The rating is a read for triage; a formal merit opinion lives with outside counsel or more thorough analysis.
- **Make the matter-creation call.** Surfaces the recommendation; user decides.
