---
name: legal-hold
description: Issue, refresh, release, or report on legal holds — drafts the hold notice as .docx, updates legal_hold fields in _log.yaml, and calendars the next refresh. Use when the user says "issue a hold", "refresh hold", "release hold", or asks for a portfolio-wide hold status report.
argument-hint: "[slug] [--issue | --refresh | --release | --status]"
---

# /legal-hold

1. If `--status` (no slug): read `_log.yaml`, produce the portfolio-wide hold report, and stop.
2. Otherwise: load `~/.claude/plugins/config/claude-for-legal/litigation-legal/matters/[slug]/matter.md` + log row.
3. Load `~/.claude/plugins/config/claude-for-legal/litigation-legal/CLAUDE.md` → privilege markings, hold template pointer, escalation norms.
4. Follow the workflow and reference below.
5. Route by flag:
   - `--issue`: capture scope, custodians, date range, systems. Draft `legal-hold-v1.docx`. Update `legal_hold` fields. Append history entry. Set `next_refresh` (default +6mo).
   - `--refresh`: capture scope/custodian changes. Draft next version. Update `last_refresh` + `next_refresh`. Flag departed custodians.
   - `--release`: capture release date, retention instruction. Draft release notice. Set `released:` field.
6. Confirm before writing. Show the user the draft notice and the log diff.

---

# Legal Hold

## Purpose

A legal hold is the most mechanical high-stakes document in-house counsel writes. The notice itself is templated. The failure modes are operational: issued too late, scoped too narrowly, never refreshed, never released. This skill owns all four phases: **issue → refresh → (release) → track**.

The `portfolio-status` skill already flags matters that lack a hold; this skill writes the holds.

## Jurisdiction assumption

Preservation duties vary materially by forum. Federal practice (the common-law duty developed in cases such as Zubulake and Residential Funding, plus Rule 37(e) on lost electronically stored information) differs from state practice; states differ from each other on trigger timing, scope, sanctions, and spoliation remedies; and in some matters regulatory preservation obligations (SEC Rule 17a-4, HIPAA, etc.) apply on top of the civil rules. The trigger, scope, and sanctions exposure cited in the draft are a starting-point read for the forum named in the matter. Confirm them with counsel before issuing, refreshing, or releasing.

## Load context

- `~/.claude/plugins/config/claude-for-legal/litigation-legal/matters/_log.yaml`: log row (`legal_hold` fields + status)
- `~/.claude/plugins/config/claude-for-legal/litigation-legal/matters/[slug]/matter.md`: matter context (counterparty, facts, key custodians from `internal_owners`)
- `~/.claude/plugins/config/claude-for-legal/litigation-legal/CLAUDE.md`: house style (hold template pointer, privilege marking, escalation norms)

**Conflicts gate — unbypassable.** Before issuing, refreshing, or releasing a hold, check `_log.yaml` for the matter slug. If the matter is not in `_log.yaml`, refuse and route:

> "I don't see [matter slug] in the matter log. Run `/litigation-legal:matter-intake` first so the conflicts check runs and the matter workspace is set up. I won't issue, refresh, or release a legal hold on a matter that hasn't been intaken — the conflicts check is the gate, and a hold issued against an unmanaged matter has no `_log.yaml` row to track `last_refresh` / `next_refresh` / `released` against."

Do not proceed on an unintaken matter. Intake is what runs conflicts and writes the `_log.yaml` row the `--refresh` / `--release` / `--status` flags operate against.
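
A minimal sketch of the gate as a lookup with no override path. It takes `_log.yaml` already parsed into a list of rows that each carry an `id` key; the helper name `require_intaken` is hypothetical.

```python
def require_intaken(matters: list[dict], slug: str) -> dict:
    """Return the log row for `slug`, or refuse. (Hypothetical helper.)"""
    # Each _log.yaml row is identified by its "id" key.
    for row in matters:
        if row.get("id") == slug:
            return row
    # No row means intake (and so the conflicts check) never ran.
    raise LookupError(
        f"{slug} is not in the matter log; "
        "run /litigation-legal:matter-intake first"
    )
```

Raising instead of returning `None` means a caller cannot drift past the gate by forgetting to check the result.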

## Modes

The command takes one flag: `--issue | --refresh | --release | --status`. With no flag, ask the user which mode to run.
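
The argument rules can be sketched with `argparse`. This only illustrates the routing (the skill is not necessarily implemented this way); `parse_invocation` is a hypothetical name.

```python
import argparse
from typing import Optional


def parse_invocation(argv: list[str]) -> tuple[Optional[str], Optional[str]]:
    """Return (slug, mode); mode is None when the user must be prompted. (Hypothetical helper.)"""
    parser = argparse.ArgumentParser(prog="legal-hold")
    parser.add_argument("slug", nargs="?")
    # At most one mode flag per invocation.
    group = parser.add_mutually_exclusive_group()
    for flag in ("issue", "refresh", "release", "status"):
        group.add_argument(f"--{flag}", dest="mode", action="store_const", const=flag)
    args = parser.parse_args(argv)
    return args.slug, args.mode
```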

### `--issue` — first issuance

Required when `legal_hold.issued == false` and the matter is active or litigation is reasonably anticipated.

**Before issuing the hold to custodians (the consequential act):** Read `## Who's using this` in `~/.claude/plugins/config/claude-for-legal/litigation-legal/CLAUDE.md`. If the Role is Non-lawyer:

> Issuing a legal hold has legal consequences — the scope, custodian list, and timing create the preservation record the company will be judged on if spoliation is argued later. Have you reviewed this with an attorney? If yes, proceed. If no, here's a brief to bring to them:
>
> [Generate a 1-page summary: the matter and trigger, the proposed scope and custodians, the forum-specific preservation rule researched, known spoliation exposure, what could go wrong (too broad / too narrow), what to ask the attorney.]
>
> If you need to find a licensed attorney, solicitor, barrister, or other authorised legal professional in your jurisdiction: your professional regulator's referral service is the fastest starting point (state bar in the US, SRA/Bar Standards Board in England & Wales, Law Society in Scotland/NI/Ireland/Canada/Australia, or your jurisdiction's equivalent).

Do not send the notice without an explicit yes. Drafting and scoping do not require the gate — issuance does.
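
A sketch of the attorney-review gate as a predicate, which also fits `--release`. The action names and the helper `review_gate_passes` are hypothetical.

```python
from typing import Optional

# Consequential acts; drafting and scoping are not gated. (Action names are hypothetical.)
GATED_ACTIONS = {"issue", "release"}


def review_gate_passes(action: str, role: str, answer: Optional[str]) -> bool:
    """True if the action may proceed past the attorney-review question. (Hypothetical helper.)"""
    if action not in GATED_ACTIONS:
        return True
    # Matches "Non-lawyer with attorney access" and "Non-lawyer without attorney access".
    if not role.strip().lower().startswith("non-lawyer"):
        return True
    # Do not proceed without an explicit yes.
    return answer is not None and answer.strip().lower() == "yes"
```

Passing this gate does not replace the confirm-before-writing step, which applies to every role.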

**Research the applicable preservation rule before issuing.** Identify the jurisdiction and the source of the preservation duty (common law, rule of civil procedure, regulatory preservation obligation, contractual). Confirm the currently operative trigger standard (when the duty attaches), scope standard (what must be preserved), and sanctions exposure (spoliation doctrine for the forum). Cite primary sources. Note that federal and state law can differ materially on trigger timing, scope, and remedy — flag the forum you're relying on. If uncertain, say so and get outside-counsel sign-off before issuing.

> **External deliverable:** the notice below is sent to custodians. Do NOT include a `PRIVILEGED & CONFIDENTIAL — ATTORNEY WORK PRODUCT — PREPARED AT THE DIRECTION OF COUNSEL` header on the outgoing notice; use the attorney-client marking in the template. Confirm the correct marking for your jurisdiction and matter.

**Inputs:**
1. **Scope:** categories of documents, data, and communications. Start specific: contracts with the counterparty, all communications referencing [project/subject], related financial records, calendar entries. `[SME VERIFY: scope too broad = operational burden; too narrow = spoliation risk]`
2. **Custodians:** named individuals likely to hold responsive material. Pull suggestions from `internal_owners` in `matter.md` and from common roles (business lead, HR partner for an employment matter, CISO for a data matter). `[SME VERIFY: the custodian list is the difference between defensible preservation and a gap argument]`
3. **Date range:** the earliest date preservation reaches back to (usually the triggering event or earlier), running through the present and continuing forward.
4. **Systems:** email, Slack/Teams, file shares, devices (including BYOD if applicable), Jira/Asana, CRM, legacy systems.
5. **Urgency:** if the company has already been served, or has received a demand threatening suit, the notice goes out today.
6. **Effective date:** the date the hold takes effect.

**Draft the notice** to each custodian, using the house template in `~/.claude/plugins/config/claude-for-legal/litigation-legal/CLAUDE.md` if one is configured; otherwise the default template below.

**Default hold notice template:**

```
[PRIVILEGED & CONFIDENTIAL — ATTORNEY-CLIENT COMMUNICATION]

DATE: [effective date]
TO: [custodian name]
FROM: [signer — per `~/.claude/plugins/config/claude-for-legal/litigation-legal/CLAUDE.md` default]
RE: LITIGATION HOLD NOTICE — [matter short name]

You are receiving this notice because [company] has determined that [one-
sentence description of the dispute / investigation, avoiding prejudicial
detail]. The law requires preservation of documents and communications
potentially relevant to this matter.

EFFECTIVE IMMEDIATELY, you must preserve:

1. All documents, emails, text messages, Slack/Teams messages, and other
   communications relating to [scope bullet 1].
2. [scope bullet 2]
3. [scope bullet 3]
...

This preservation obligation applies to:
- Email (including sent, archived, deleted folders)
- Slack/Teams/messaging platforms
- Shared drives and cloud storage
- Personal devices used for company business (BYOD)
- Paper documents
- Voicemails
- Calendar entries and meeting notes

DO NOT:
- Delete, modify, destroy, or dispose of any potentially responsive material
- Auto-delete or "Inbox Zero" any email or messaging

Coordinate with [legal contact] before sharing this notice with direct reports
or IT.

Direct questions about this notice or your preservation obligations to [legal
contact]. You may continue to discuss the underlying business subject matter
with colleagues as needed for your work, but do not discuss this legal notice,
the litigation, or legal strategy.

IF YOU ARE UNSURE whether something is covered, ERR ON THE SIDE OF PRESERVING.

Please acknowledge receipt of this notice by [reply / link / form] within
three business days. If you have questions, contact [signer email].

This notice remains in effect until you receive written notice of its
release. You may be asked to reaffirm compliance at periodic intervals.

[Signer signature block]
```
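
The template marks every blank with square brackets, and some blanks wrap across lines. One possible way to catch a blank left unfilled is sketched here; `unfilled_placeholders` is hypothetical, and it assumes the bracketed privilege marking is meant to stay in the notice.

```python
import re

# "[^\]]" also matches newlines, so placeholders that wrap lines are caught.
PLACEHOLDER = re.compile(r"\[[^\]]+\]")


def unfilled_placeholders(notice: str) -> list[str]:
    """List bracketed blanks still present in a drafted notice. (Hypothetical helper.)"""
    # Collapse internal line breaks so each placeholder reads on one line.
    found = (" ".join(match.split()) for match in PLACEHOLDER.findall(notice))
    # Assumption: the privilege marking keeps its brackets and is not a blank.
    return [p for p in found if not p.startswith("[PRIVILEGED")]
```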

**Send gate (closing note on the draft):** Append this note to the in-chat preview of the notice, and strip it before the notice goes to custodians:

> This is a draft legal hold notice for attorney review, not a notice ready to issue. Issuing a hold triggers preservation obligations the company will be judged on in any later spoliation argument, and the notice itself may be discoverable. A licensed attorney reviews, approves, and issues. Do not distribute this draft unreviewed.
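
Two pieces of text must stay out of the custodian copy: this closing note and the work-product header. A rough sketch of that check, assuming plain substring matching on the notice text is enough; `outgoing_problems` is a hypothetical name.

```python
# Internal-only text, keyed by a phrase that identifies it.
INTERNAL_ONLY = {
    "attorney work product": "work-product header",
    "draft legal hold notice for attorney review": "send-gate note",
}


def outgoing_problems(notice: str) -> list[str]:
    """Name any internal-only text left in the custodian copy. (Hypothetical helper.)"""
    # Normalize case and whitespace so wrapped lines still match.
    text = " ".join(notice.lower().split())
    return [label for phrase, label in INTERNAL_ONLY.items() if phrase in text]
```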

**Writes:**
- `~/.claude/plugins/config/claude-for-legal/litigation-legal/matters/[slug]/legal-hold-v1.docx` via the `docx` skill
- Appends to `~/.claude/plugins/config/claude-for-legal/litigation-legal/matters/[slug]/history.md`:
  ```
  ## [YYYY-MM-DD] — Legal hold issued

  Hold issued to [N] custodians: [list].
  Scope: [one-line summary].
  Next refresh: [YYYY-MM-DD (default issued + 6 months)].
  ```
- Updates `_log.yaml` row:
  ```yaml
  legal_hold:
    issued: true
    issued_date: [YYYY-MM-DD]
    scope: "[one-line summary]"
    custodians: [list]
    last_refresh: [YYYY-MM-DD]   # same as issued_date on first issuance
    next_refresh: [YYYY-MM-DD]   # default: issued_date + 6 months
    released: null
  ```
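
"Issued + 6 months" needs a rule for month ends, since 31 August has no counterpart in February. A minimal sketch that builds the `legal_hold` fields, assuming the date is clamped to the last day of the target month; `add_months` and `issued_fields` are hypothetical helpers.

```python
import calendar
from datetime import date


def add_months(start: date, months: int) -> date:
    """Add calendar months. (Hypothetical helper.)"""
    years, month_index = divmod(start.month - 1 + months, 12)
    year, month = start.year + years, month_index + 1
    # Assumption: clamp to the last valid day when the target month is shorter.
    day = min(start.day, calendar.monthrange(year, month)[1])
    return date(year, month, day)


def issued_fields(issued: date, scope: str, custodians: list[str],
                  cadence_months: int = 6) -> dict:
    """Build the legal_hold block for a first issuance. (Hypothetical helper.)"""
    return {
        "issued": True,
        "issued_date": issued.isoformat(),
        "scope": scope,
        "custodians": list(custodians),
        "last_refresh": issued.isoformat(),  # same as issued_date on first issuance
        "next_refresh": add_months(issued, cadence_months).isoformat(),
        "released": None,
    }


print(add_months(date(2025, 8, 31), 6))  # 2026-02-28
```

Clamping moves the refresh slightly earlier rather than later, which errs toward preservation.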

### `--refresh` — periodic reaffirmation

Refresh cadence: 6 months by default, adjustable per matter. When `next_refresh < today`, or when the user invokes `--refresh` manually, the skill drafts a refresh notice.

**Inputs:**
1. Any **scope changes** since last refresh (new topics surfaced in discovery, new custodians, new systems).
2. Any **custodians to add or remove** (departures need special handling — see below).
3. The **re-confirmation language** custodians will be asked to acknowledge.

**Refresh notice template:** similar to issuance; opens with "This is a reaffirmation of the legal hold originally issued [date]." Lists current scope (amended if needed). Requests re-acknowledgment.

**Departed custodians:** if a custodian has left the company since the last refresh, the skill flags a preservation action item: IT must preserve the departed employee's files and email archive at the system level, because a notice to the individual is not enough. The skill records this in `history.md` as a separate entry requiring action.
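
A sketch of that flagging step, producing one `history.md` entry per departure. It assumes the user supplies the list of current staff (the skill does not reach into HR systems); the entry wording and the name `departure_entries` are hypothetical.

```python
from datetime import date


def departure_entries(custodians: list[str], current_staff: set[str],
                      today: date) -> list[str]:
    """Return one action-required history entry per departed custodian. (Hypothetical helper.)"""
    # Assumption: current_staff is confirmed by the user; the entry text is illustrative.
    return [
        f"## {today.isoformat()}: Action required, departed custodian\n\n"
        f"{name} has left the company. IT to preserve files and email archive."
        for name in custodians
        if name not in current_staff
    ]
```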

**Writes:**
- `~/.claude/plugins/config/claude-for-legal/litigation-legal/matters/[slug]/legal-hold-v[N].docx` (next version number)
- `history.md` entry
- `_log.yaml`: updates `last_refresh` and `next_refresh` fields; modifies `custodians` list if changed
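
The refresh writes can be sketched as two small functions: one picks the next version number from the files already in the matter folder, the other updates the log fields. Both names are hypothetical, and the sketch assumes `next_refresh` has already been computed from the matter's cadence.

```python
import re
from datetime import date

VERSIONED = re.compile(r"legal-hold-v(\d+)\.docx")


def next_hold_filename(existing: list[str]) -> str:
    """Pick the next legal-hold-v[N].docx name. (Hypothetical helper.)"""
    # Compare as integers so v10 ranks above v9; the release notice never matches.
    versions = [int(m.group(1)) for name in existing if (m := VERSIONED.fullmatch(name))]
    return f"legal-hold-v{max(versions, default=0) + 1}.docx"


def refreshed_fields(hold: dict, today: date, next_refresh: date,
                     add: list[str], remove: list[str]) -> dict:
    """Return an updated copy of the legal_hold block. (Hypothetical helper.)"""
    kept = [c for c in hold["custodians"] if c not in remove]
    kept += [c for c in add if c not in kept]
    return {
        **hold,
        "custodians": kept,
        "last_refresh": today.isoformat(),
        "next_refresh": next_refresh.isoformat(),
    }
```

Returning a copy leaves the old block intact, so the two can be shown to the user as the log diff before anything is written.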

### `--release` — close the hold

Usually run at matter close. Confirm the matter is truly over: not on appeal, not likely to reopen, and the statute of limitations has expired on related claims.

**Before releasing the hold (the consequential act, since held material can return to normal retention):** Read `## Who's using this` in `~/.claude/plugins/config/claude-for-legal/litigation-legal/CLAUDE.md`. If the Role is Non-lawyer:

> Releasing a legal hold has legal consequences — once released, custodians may begin deleting material. Release at the wrong time creates spoliation exposure. Have you reviewed this with an attorney? If yes, proceed. If no, here's a brief to bring to them:
>
> [Generate a 1-page summary: the matter status, why release is proposed now, related-claim / appeal / SOL exposure, custodian impact, what could go wrong, what to ask the attorney.]
>
> If you need to find a licensed attorney, solicitor, barrister, or other authorised legal professional in your jurisdiction: your professional regulator's referral service is the fastest starting point (state bar in the US, SRA/Bar Standards Board in England & Wales, Law Society in Scotland/NI/Ireland/Canada/Australia, or your jurisdiction's equivalent).

Do not send the release notice without an explicit yes.

**Inputs:**
1. Confirmation of release authority (usually the signer or GC).
2. Release date.
3. Retention instruction — what happens to the material that was under hold? (Return to normal retention? Continue preserving for defined period? Transfer to archive?)

**Release notice template:** one paragraph, formal. "The litigation hold issued [date] regarding [matter] is released effective [date]. Normal retention resumes."

**Writes:**
- `~/.claude/plugins/config/claude-for-legal/litigation-legal/matters/[slug]/legal-hold-release.docx`
- `history.md` entry
- `_log.yaml`: sets `released: [YYYY-MM-DD]`
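
A minimal sketch of the release checks and the log update. The keyword flags stand in for answers the user confirms (they are not `_log.yaml` fields), and `released_fields` is a hypothetical name.

```python
from datetime import date


def released_fields(hold: dict, release_date: date, *, on_appeal: bool,
                    may_reopen: bool, related_claims_open: bool,
                    authority_confirmed: bool) -> dict:
    """Return a copy of the hold with `released` set, or refuse. (Hypothetical helper.)"""
    # Each flag is an assumed stand-in for a user-confirmed answer.
    checks = {
        "matter is on appeal": on_appeal,
        "matter may reopen": may_reopen,
        "limitations period still open on related claims": related_claims_open,
        "release authority not confirmed": not authority_confirmed,
    }
    blockers = [reason for reason, blocked in checks.items() if blocked]
    if blockers:
        raise ValueError("cannot release: " + "; ".join(blockers))
    return {**hold, "released": release_date.isoformat()}
```

The flags are keyword-only with no defaults, so every question has to be answered before a release goes through.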

### `--status` — report across the portfolio

Read `_log.yaml`. Produce a report:

```markdown
# Legal Hold Status — [today]

## Active holds

| Matter | Issued | Last refresh | Next refresh | Custodians | Status |
|---|---|---|---|---|---|
| [slug] | [date] | [date] | [date] | [N] | [ok / ⚠️ refresh due / ❌ overdue] |

## ⚠️ Attention

- **Refresh overdue:** [list slugs where next_refresh < today]
- **Refresh due within 30 days:** [list]
- **Matters active without hold issued:** [list — high/critical risk first]
- **Matters closed with hold still active:** [list — consider release]

## Recently released

[last 5 released holds with dates]
```
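
The four Attention lists can be sketched as one pass over the log. The row keys `id`, `status`, and `risk` come from the `_log.yaml` schema, the statuses checked for a missing hold follow the `portfolio-status` hold-gap rule, and the name `attention_lists` is hypothetical.

```python
from datetime import date, timedelta

RISK_ORDER = {"critical": 0, "high": 1}  # medium and low sort last
HOLD_GAP_STATUSES = {"threatened", "active", "discovery", "trial", "appeal"}


def attention_lists(rows: list[dict], today: date) -> dict[str, list[str]]:
    """Sort matter slugs into the four Attention lists. (Hypothetical helper.)"""
    out = {"overdue": [], "due_soon": [], "no_hold": [], "closed_with_hold": []}
    # Rows carry "id", "status", and "risk".
    for row in sorted(rows, key=lambda r: RISK_ORDER.get(r.get("risk"), 2)):
        hold = row.get("legal_hold") or {}
        if not hold.get("issued"):
            if row["status"] in HOLD_GAP_STATUSES:
                out["no_hold"].append(row["id"])
            continue
        if hold.get("released"):
            continue  # released holds need no attention
        if row["status"] == "closed":
            out["closed_with_hold"].append(row["id"])
        # str() accepts either an ISO string or a date object from the YAML loader.
        due = date.fromisoformat(str(hold["next_refresh"]))
        if due < today:
            out["overdue"].append(row["id"])
        elif due <= today + timedelta(days=30):
            out["due_soon"].append(row["id"])
    return out
```

A closed matter with an unreleased hold can appear in two lists: the hold stays in force, and due for refresh, until it is released.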

The report runs either as its own command (`/legal-hold --status` with no slug) or as a section of the portfolio rollup when `/portfolio-status` invokes it.

## Integration with portfolio-status

The `portfolio-status` skill already flags "Hold not issued on active litigation." This skill resolves those flags. Cross-reference it in the briefing when a matter is opened: if `legal_hold.issued == false`, `/matter-intake` closes by offering to run `/legal-hold --issue`.

## What this skill does not do

- **Enforce preservation.** It issues the notice; IT/custodians preserve. The skill flags when a custodian leaves (so IT can preserve at system level) but doesn't reach into systems.
- **Make scope calls alone.** The skill proposes scope from matter context; the user confirms. Scope too broad = operational burden. Scope too narrow = spoliation risk. User's judgment.
- **Auto-refresh without review.** Even when `next_refresh` comes up, the user reviews scope changes before the refresh notice goes out.
- **Send the notice.** The skill drafts the .docx; the user emails it per house convention. (Future integration: a Gmail/O365 MCP could send it directly after user review.)
