---
name: matter-briefing
description: Deep briefing on one matter — current posture, what's changed, next deadline, open questions, and a risk re-assessment check, ready before a GC update or outside counsel call. Use when the user says "brief me on [matter]", "where are we on [matter]", or needs a read on a specific matter.
argument-hint: "[slug]"
---

# /matter-briefing

1. Load `~/.claude/plugins/config/claude-for-legal/litigation-legal/CLAUDE.md` → risk calibration + relevant stakeholders.
2. Follow the workflow and reference below.
3. Read `~/.claude/plugins/config/claude-for-legal/litigation-legal/matters/[slug]/matter.md` + `~/.claude/plugins/config/claude-for-legal/litigation-legal/matters/[slug]/history.md` + the matter's row in `_log.yaml`.
4. Produce briefing: current posture, what's changed since last update, next deadline, open questions, risk re-assessment check ("does the `risk:` field still reflect reality?").
5. Flag staleness: if `last_updated` is more than 30 days old, say so.

---

# Matter Briefing

## Purpose

Give counsel a clean read on one matter in the time it takes to walk to a conference room: current posture, what's changed, what's next, and what's worth reconsidering.

## Load context

- `~/.claude/plugins/config/claude-for-legal/litigation-legal/matters/_log.yaml` — structured row
- `~/.claude/plugins/config/claude-for-legal/litigation-legal/matters/[slug]/matter.md` — narrative intake
- `~/.claude/plugins/config/claude-for-legal/litigation-legal/matters/[slug]/history.md` — event log
- `~/.claude/plugins/config/claude-for-legal/litigation-legal/CLAUDE.md` — risk calibration (so "risk: high" means something specific, not generic)
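
A minimal sketch of how these four files relate to one slug. The directory layout comes from the list above; the function name `context_paths` and the dictionary keys are hypothetical, introduced only for illustration.

```python
from pathlib import Path

# Root directory shared by every path listed above.
PLUGIN_ROOT = Path("~/.claude/plugins/config/claude-for-legal/litigation-legal")


def context_paths(slug: str, root: Path = PLUGIN_ROOT) -> dict[str, Path]:
    """Hypothetical helper: map a matter slug to the files a briefing reads."""
    root = root.expanduser()  # expand the leading "~" to the home directory
    matters = root / "matters"
    # The key names below are illustrative assumptions.
    return {
        "log": matters / "_log.yaml",              # shared across all matters
        "matter": matters / slug / "matter.md",    # narrative intake
        "history": matters / slug / "history.md",  # event log
        "calibration": root / "CLAUDE.md",         # risk calibration
    }
```

Only `matter.md` and `history.md` depend on the slug; the log and the risk calibration are shared.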

**Conflicts gate — unbypassable.** Before briefing, check `_log.yaml` for the matter slug. If the matter is not in `_log.yaml`, refuse and route:

> "I don't see [matter slug] in the matter log. Run `/litigation-legal:matter-intake` first so the conflicts check runs and the matter workspace is set up. I won't build a briefing on a matter that hasn't been intaken — the conflicts check is the gate."

## Input

Slug (required). If the slug is ambiguous or missing, ask the user to pick from a list of active matters.
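
The input rule and the conflicts gate can be sketched together, since both turn on looking the slug up in `_log.yaml`. In this sketch the log is already parsed into a dict that maps each matter slug to its row, a row with `status: closed` is left out of the active list, and the caller passes `None` when the slug is missing or ambiguous. The names `resolve_matter` and `MatterNotLogged` are hypothetical.

```python
from typing import Optional


class MatterNotLogged(Exception):
    """Hypothetical: raised when the conflicts gate refuses a slug."""


def resolve_matter(
    query: Optional[str], rows: dict[str, dict]
) -> tuple[Optional[dict], list[str]]:
    """Hypothetical helper: return (row, []) or (None, slugs_to_pick_from)."""
    # Closed matters stay in the log with status "closed"; leave them out.
    active = [slug for slug, r in rows.items() if r.get("status") != "closed"]

    # Missing or ambiguous slug: offer every active matter.
    if not query:
        return None, active

    # Exact match: the matter is in the log, so the gate passes.
    if query in rows:
        return rows[query], []

    # Nothing in the log: refuse and route to intake.
    raise MatterNotLogged(
        f"I don't see {query} in the matter log. "
        "Run /litigation-legal:matter-intake first."
    )
```

Raising an exception rather than returning an empty row means a caller cannot slip past the gate by forgetting to check a return value.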

## The briefing

```markdown
[WORK-PRODUCT HEADER — per plugin config ## Outputs — differs by role; see `## Who's using this`]

# [Matter Name] — Briefing as of [today]

**Status:** [status / stage]
**Risk:** [rating] ([severity] × [likelihood])
**Materiality:** [category]
**Outside counsel:** [firm — lead]
**Last updated:** [date] [flag ⚠️ STALE if >30d]
**Conflicts:** [status — flag ⚠️ if `pending` or `not-run`]

---

## One-paragraph summary

[Current posture. What are we doing and why. Name the pivot fact if one is captured.]

## What's changed recently

[Last 3-5 entries from history.md, most recent first. If history is thin, say so.]

## What's next

- **Immediate deadline:** [next_deadline + what it is]
- **Upcoming milestones:** [anything dated in matter.md or recent history]
- **Decisions pending:** [open questions flagged in matter.md]

## Exposure

[Range + any change since intake. If reserved, current reserve + whether recalibration is overdue.]

## Internal owners

[Who's looped in; whether anyone should be looped in and isn't]

## Risk re-assessment check

*A prompt, not an answer.*

- Does `risk: [rating]` still feel right, or has the case moved?
- Does `materiality: [category]` still match? (New facts might push toward reserve or disclosure.)
- Any new stakeholder the matter needs (e.g., CISO becomes relevant after a discovery development)?

## Open questions

[From matter.md and anything unresolved in history]

## For the conversation

[If user specified a purpose — "brief me before the call with outside counsel" — tailor the final section: questions to ask, decisions to get, updates to extract. If no purpose given, omit this section.]
```
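
Two parts of the template follow mechanical rules: the **Conflicts** flag and the "What's changed recently" list. A minimal sketch, assuming `history.md` is already parsed into `(date, text)` pairs and that "thin" means fewer than three entries (the low end of the 3-5 range). The function names, the bullet format, and the wording of the thin-history note are hypothetical.

```python
from datetime import date

FLAGGED_CONFLICTS = {"pending", "not-run"}  # statuses the template flags
THIN_HISTORY = 3  # assumption: fewer than 3 entries counts as "thin"


def conflicts_line(status: str) -> str:
    """Hypothetical helper: render the Conflicts header line."""
    flag = " ⚠️" if status in FLAGGED_CONFLICTS else ""
    return f"**Conflicts:** {status}{flag}"


def recent_changes(entries: list[tuple[date, str]], limit: int = 5) -> list[str]:
    """Hypothetical helper: up to `limit` history entries, most recent first."""
    newest = sorted(entries, key=lambda entry: entry[0], reverse=True)[:limit]
    lines = [f"- {day.isoformat()}: {text}" for day, text in newest]
    # Say so when history is thin instead of padding the section.
    if len(entries) < THIN_HISTORY:
        lines.append(f"History is thin (entries on file: {len(entries)}).")
    return lines
```

A `pending` or `not-run` conflicts status is flagged in the header but does not stop the briefing; only a matter missing from `_log.yaml` triggers the refusal.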

## Staleness

If `last_updated > 30 days ago`: flag at the top AND suggest running `/litigation-legal:matter-update [slug]` after the meeting to capture whatever's discussed.
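
A minimal sketch of the check, assuming `last_updated` is already parsed into a `date` and the age is counted in calendar days. The function name `staleness` and the wording of the suggestion are hypothetical.

```python
from datetime import date
from typing import Optional

STALE_AFTER_DAYS = 30  # threshold from the rule above


def staleness(slug: str, last_updated: date, today: date) -> tuple[str, Optional[str]]:
    """Hypothetical helper: return (header line, follow-up suggestion or None)."""
    line = f"**Last updated:** {last_updated.isoformat()}"
    # Assumption: age is measured in calendar days.
    age_days = (today - last_updated).days
    if age_days > STALE_AFTER_DAYS:
        suggestion = (
            f"Run /litigation-legal:matter-update {slug} after the meeting "
            "to capture whatever is discussed."
        )
        return f"{line} ⚠️ STALE", suggestion
    return line, None
```

The comparison is strict: a matter updated exactly 30 days ago is not flagged, and one updated 31 days ago is.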

## Tone

This is not marketing. Say what's known; flag what's not. If a matter has thin history and was just opened, the briefing is short — and that's correct. Don't pad.

## Close with the next-steps decision tree

End with the next-steps decision tree per CLAUDE.md `## Outputs`. Customize the options to what this skill just produced — the five default branches (draft the X, escalate, get more facts, watch and wait, something else) are a starting point, not a lock-in. The tree is the output; the lawyer picks.

## What this skill does not do

- Predict outcomes. Risk rating is a captured judgment, not a forecast.
- Recommend strategy. It surfaces questions; counsel answers them.
- Re-triage. If the user wants to re-triage, that's a `/litigation-legal:matter-update` with field changes. This skill reads; it doesn't write.
