---
name: matter-close
description: Close a matter — capture outcome, final exposure, and lessons, then archive it out of the active portfolio without deleting the record. Use when the user wants to close a matter, says "[matter] is done", or needs to record a settlement, dismissal, judgment, withdrawal, or consolidation outcome.
argument-hint: "[slug]"
---

# /matter-close

1. Follow the workflow and reference below.
2. Confirm slug and current status.
3. Capture the outcome: resolution type (settled, dismissed, judgment for/against, withdrawn, consolidated, other), resolution date, final exposure/cost, lessons.
4. Show the user the close entry and the `_log.yaml` changes; write nothing without an explicit yes.
5. Update `_log.yaml`: set `status: closed`, add the `closed: YYYY-MM-DD`, `outcome:`, and `final_cost:` fields, and refresh `last_updated:`.
6. Append the final entry to `~/.claude/plugins/config/claude-for-legal/litigation-legal/matters/[slug]/history.md` and a closing block to the end of `matter.md` in the same folder.
7. The matter stays in `_log.yaml` and `~/.claude/plugins/config/claude-for-legal/litigation-legal/matters/[slug]/`; nothing is deleted. `/portfolio-status` filters it out of active rollups.

---

# Matter Close

## Purpose

Matters end. The outcome is the single most valuable data point the portfolio generates, because it calibrates the risk framework for future matters. Closing a matter records the outcome in structured fields so the record stays useful, not just archived.

## Load context

- `~/.claude/plugins/config/claude-for-legal/litigation-legal/matters/_log.yaml` — find the row
- `~/.claude/plugins/config/claude-for-legal/litigation-legal/matters/[slug]/matter.md` — reference (intake context)
- `~/.claude/plugins/config/claude-for-legal/litigation-legal/matters/[slug]/history.md` — append target

**Conflicts gate — unbypassable.** Before closing, check `_log.yaml` for the matter slug. If the matter is not in `_log.yaml`, refuse and route:

> "I don't see [matter slug] in the matter log. Nothing to close — either the slug is wrong or the matter was never intaken through `/litigation-legal:matter-intake`. Check the slug first; if it genuinely was never intaken, there's no row to update and no file structure to close."

## Input

Slug (required).

## The close

### 1. Resolution type

- `settled` — with counterparty, dollar amount, structural terms
- `dismissed` — with or without prejudice, by what mechanism
- `judgment-for-us` — at what stage, appeal exposure
- `judgment-against-us` — at what stage, appeal status, exposure crystallized
- `withdrawn` — by counterparty, circumstances
- `consolidated` — merged into another matter (provide slug of parent)
- `other` — with explanation
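The list above can be read as a lookup from resolution type to the details to ask for. A rough sketch: the type names come from the list, while the detail keys (`amount`, `parent_slug`, and so on) and `missing_details` are hypothetical labels.

```python
# Keys are the resolution types above; the detail names are hypothetical.
RESOLUTION_DETAILS = {
    "settled": ("counterparty", "amount", "structural_terms"),
    "dismissed": ("prejudice", "mechanism"),
    "judgment-for-us": ("stage", "appeal_exposure"),
    "judgment-against-us": ("stage", "appeal_status", "exposure"),
    "withdrawn": ("counterparty", "circumstances"),
    "consolidated": ("parent_slug",),
    "other": ("explanation",),
}


def missing_details(resolution_type: str, details: dict) -> list:
    """Return the details still to ask the user for."""
    if resolution_type not in RESOLUTION_DETAILS:
        raise ValueError(f"Unknown resolution type: {resolution_type}")
    # None or "" counts as missing; an amount of 0 counts as answered.
    return [
        name
        for name in RESOLUTION_DETAILS[resolution_type]
        if details.get(name) in (None, "")
    ]
```

For example, `missing_details("consolidated", {})` returns `["parent_slug"]`, which is the cue to ask for the parent matter.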

### 2. Resolution date

The date the matter actually ended (settlement executed, order issued, dismissal filed).

### 3. Final exposure

- Actual cost to the company (settlement amount + fees + injunctive/structural cost)
- Actual cost vs. the initial exposure range at intake (did we call it?)
- Reserve accuracy (if a reserve was booked): booked vs. actual
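These three figures reduce to simple arithmetic. A minimal sketch, assuming structural cost can be expressed in dollars and the booked reserve was meant to cover the same components as actual cost (check the company's reserve policy). The function name and the sample figures are hypothetical.

```python
from decimal import Decimal
from typing import Optional


def final_exposure(
    settlement: Decimal,
    fees: Decimal,
    structural: Decimal,
    intake_low: Decimal,
    intake_high: Decimal,
    reserve: Optional[Decimal] = None,
) -> dict:
    """Hypothetical helper: compare actual cost to intake range and reserve."""
    actual = settlement + fees + structural
    if actual < intake_low:
        vs_intake = "below range"
    elif actual > intake_high:
        vs_intake = "above range"
    else:
        vs_intake = "within range"
    # Assumption: reserve and actual cover the same cost components.
    # Positive variance means under-reserved; None means nothing was booked.
    variance = None if reserve is None else actual - reserve
    return {"actual": actual, "vs_intake": vs_intake, "reserve_variance": variance}


# Hypothetical figures, for illustration only.
example = final_exposure(
    Decimal("400000"), Decimal("150000"), Decimal("50000"),
    Decimal("250000"), Decimal("500000"), reserve=Decimal("450000"),
)
```

With those figures, actual cost is 600,000, which is above the 250,000 to 500,000 intake range and 150,000 over the reserve.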

### 4. Lessons

Two or three sentences. What did we get right? What did we misjudge? Anything the intake should have flagged earlier?

This is the part future counsel will reread. Be honest. "Misjudged likelihood — plaintiff firm was more aggressive than expected" is worth more than "resolved favorably."

### 5. Seed doc prompt

Ask for the path to the settlement agreement, final order, or dismissal, if one is available. Not required.

## Writing

**Before closing the matter (the consequential act: the matter is archived and active tracking ends):** Read `## Who's using this` in `~/.claude/plugins/config/claude-for-legal/litigation-legal/CLAUDE.md`. If the Role is Non-lawyer, tell the user:

> Closing a matter has legal consequences — it ends active tracking, may affect any associated legal hold (run `/legal-hold --release` separately if appropriate), and establishes the final record the company relies on. Have you reviewed this with an attorney? If yes, proceed. If no, here's a brief to bring to them:
>
> [Generate a 1-page summary: the matter, resolution type and terms, final exposure vs. initial, reserve accuracy, related matters or appeals still live, what could go wrong with premature closure, what to ask the attorney.]
>
> If you need to find a licensed attorney, solicitor, barrister, or other authorised legal professional in your jurisdiction: your professional regulator's referral service is the fastest starting point (state bar in the US, SRA/Bar Standards Board in England & Wales, Law Society in Scotland/NI/Ireland/Canada/Australia, or your jurisdiction's equivalent).

Do not write the close fields or append the close entry without an explicit yes.
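One way to read the gate as a decision rule, assuming the attorney-review question applies only to non-lawyers and that every role still has to confirm the write. The function names and return labels are hypothetical.

```python
def is_explicit_yes(answer: str) -> bool:
    """Only a literal yes counts; silence or a vague reply does not."""
    return answer.strip().lower() == "yes"


def next_step(role: str, attorney_reviewed: str, write_confirmed: str) -> str:
    """Hypothetical helper: decide what the skill does next."""
    # Assumption: only the Non-lawyer role is asked about attorney review.
    if role == "Non-lawyer" and not is_explicit_yes(attorney_reviewed):
        return "generate-attorney-brief"
    # Assumption: every role confirms before anything is written.
    if not is_explicit_yes(write_confirmed):
        return "stop"
    return "write"
```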

### Update `~/.claude/plugins/config/claude-for-legal/litigation-legal/matters/_log.yaml`

```yaml
status: closed
closed: [YYYY-MM-DD]
outcome: [resolution-type]   # one of the values from step 1, Resolution type
final_cost: [dollar amount]
last_updated: [today]   # close is the last touch; record it
```

Retain all existing fields. Do not delete the row.
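A sketch of the update as a merge over the existing row, assuming the row is already parsed into a dict. `close_row` and its parameters are hypothetical.

```python
from datetime import date
from typing import Optional


def close_row(
    row: dict,
    closed_date: date,
    outcome: str,
    final_cost: int,
    today: Optional[date] = None,
) -> dict:
    """Hypothetical helper: return a closed copy of a log row."""
    today = today or date.today()
    return {
        **row,  # keep every existing field; only the keys below change
        "status": "closed",
        "closed": closed_date.isoformat(),
        "outcome": outcome,
        "final_cost": final_cost,
        "last_updated": today.isoformat(),
    }
```

Returning a copy leaves the original row available for the before/after view shown to the user. Many YAML loaders drop comments on a load-and-dump round trip, so editing the row in place may be safer than rewriting the whole file.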

### Append final entry to `~/.claude/plugins/config/claude-for-legal/litigation-legal/matters/[slug]/history.md`

```markdown
## [YYYY-MM-DD] — Matter closed: [resolution-type]

**Resolution:** [narrative — what happened, on what terms]
**Final cost:** [amount + structural terms if any]
**vs. initial exposure:** [compare to matter.md intake range]
**Reserve accuracy:** [if applicable]

**Lessons:**
[2-3 sentences — honest retrospective]

**Related doc:** [settlement agreement / final order / etc., if provided]
```
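A sketch of filling the template, assuming the two conditional lines (reserve accuracy, related doc) are omitted when they don't apply. `render_close_entry` and its parameter names are hypothetical.

```python
from datetime import date
from typing import Optional


def render_close_entry(
    closed: date,
    outcome: str,
    resolution: str,
    final_cost: str,
    vs_initial: str,
    reserve_accuracy: Optional[str] = None,
    lessons: str = "",
    related_doc: Optional[str] = None,
) -> str:
    """Hypothetical helper: build the final history.md entry."""
    lines = [
        # \u2014 is the dash used in the template heading.
        f"## {closed.isoformat()} \u2014 Matter closed: {outcome}",
        "",
        f"**Resolution:** {resolution}",
        f"**Final cost:** {final_cost}",
        f"**vs. initial exposure:** {vs_initial}",
    ]
    # Assumption: conditional lines are dropped when they don't apply.
    if reserve_accuracy:
        lines.append(f"**Reserve accuracy:** {reserve_accuracy}")
    lines += ["", "**Lessons:**"]
    if lessons:  # skipped lessons stay empty; nothing is invented
        lines.append(lessons)
    if related_doc:
        lines += ["", f"**Related doc:** {related_doc}"]
    return "\n".join(lines) + "\n"
```

The `**Lessons:**` label is always written, so an empty section shows that the user skipped it.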

### Touch `~/.claude/plugins/config/claude-for-legal/litigation-legal/matters/[slug]/matter.md`

Add a closing block at the end (don't modify earlier sections — they're the historical intake):

```markdown
---

## Closed [YYYY-MM-DD]

[Resolution summary in one paragraph. Pointer to the final history entry for detail.]
```
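A minimal append-only sketch, assuming `matter.md` is UTF-8 and already exists from intake. `append_closing_block` is a hypothetical name.

```python
from datetime import date
from pathlib import Path


def append_closing_block(matter_md: Path, closed: date, summary: str) -> None:
    """Hypothetical helper: add the closing block without touching intake text."""
    # Assumption: the file exists; read_text raises if intake never created it.
    existing = matter_md.read_text(encoding="utf-8")
    # Guarantee a blank line before "---" whether or not the file ends in a newline.
    lead = "\n" if existing.endswith("\n") else "\n\n"
    block = f"{lead}---\n\n## Closed {closed.isoformat()}\n\n{summary}\n"
    with matter_md.open("a", encoding="utf-8") as handle:  # append mode only
        handle.write(block)
```

The blank line matters: in Markdown, `---` directly under a paragraph line turns that line into a heading, which would change how the intake text renders.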

## Confirm

Before writing anything, show the user the full close entry and the `_log.yaml` changes.

## What this skill does not do

- Delete matters. Closed matters stay in `_log.yaml` and on disk; they're the training set for the portfolio's judgment.
- Re-open matters. If a closed matter comes back (appeal, related litigation), open a new matter whose `matter.md` references the closed one.
- Supply lessons the user didn't state. If the user skips the lessons section, leave it empty rather than invent content.
