---
name: matter-intake
description: Intake a new matter — uniform questions covering identification, conflicts, source, risk triage, materiality, outside counsel, owners, legal hold, and key dates; writes matter.md and history.md and appends a structured row to _log.yaml. Use when the user says "new matter", "intake this matter", or wants to bring a new matter into the portfolio.
argument-hint: "[optional matter name]"
---

# /matter-intake

1. Load `~/.claude/plugins/config/claude-for-legal/litigation-legal/CLAUDE.md` → risk calibration (for triage), landscape (for context, conflicts method), stakeholders (for who to loop in).
2. Follow the workflow and reference below.
3. Run the uniform intake: identification, conflicts check, source, risk triage, materiality, outside counsel, internal owners, legal hold, key dates, initial posture.
4. Generate the slug from the matter name (lowercase, hyphens, year) and confirm it is unique in `_log.yaml`.
5. Confirm with the user before writing anything: "Here's the row I'll write. Any edits?"
6. Create `~/.claude/plugins/config/claude-for-legal/litigation-legal/matters/[slug]/matter.md`, the full narrative intake.
7. Create `~/.claude/plugins/config/claude-for-legal/litigation-legal/matters/[slug]/history.md`, seeded with the intake as the first entry.
8. Append the structured row to `~/.claude/plugins/config/claude-for-legal/litigation-legal/matters/_log.yaml`.

---

# Matter Intake

## Purpose

Every new matter goes through the same intake so the portfolio stays comparable. Uniform rows in `_log.yaml` let the status skill roll matters up into one view. The narrative in `matter.md` captures what the row can't. The `history.md` file seeded here becomes the matter's event record.

## Load context

- `~/.claude/plugins/config/claude-for-legal/litigation-legal/CLAUDE.md` — risk calibration (triage thresholds, materiality, settlement ladder), landscape (stakeholders, outside counsel bench).
- `~/.claude/plugins/config/claude-for-legal/litigation-legal/matters/_log.yaml` — to confirm slug uniqueness.

## The intake

### 1. Identification

- Matter name (as commonly referenced, e.g., "Acme v. Us 2026")
- Counterparty
- Matter type: `contract | employment | ip | regulatory | investigation | product | other`
- Our role: `plaintiff | defendant | claimant | respondent | investigated`
  - If the practice profile's `## Side` is `plaintiff`, `defense`, or a "both — default X" variant, pre-fill the role from that default and confirm. If `## Side` is `varies by matter`, ask cold. Never silently assume a posture the practice profile hasn't set.
  - The role drives downstream skills: plaintiff-posture matters route risk triage to case value / contingency economics; defense-posture matters route to exposure / reserves / insurance tender.
- Jurisdiction (court, arbitration forum, or regulatory body)
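
A minimal sketch of the role pre-fill rule, showing when the skill may suggest a role and when it must ask cold. The function name `suggest_role` is hypothetical, and mapping `defense` to the `defendant` role is an assumption; the user still confirms whatever is suggested.

```python
from typing import Optional

# Assumption: a `defense` profile pre-fills the `defendant` role.
SIDE_TO_ROLE = {"plaintiff": "plaintiff", "defense": "defendant"}


def suggest_role(side: Optional[str]) -> Optional[str]:
    """Hypothetical helper: role to pre-fill, or None to ask cold."""
    if not side:
        return None  # profile sets no posture, so assume nothing
    side = side.strip().lower()
    if side.startswith("both"):
        # Use the word after "default" in a "both ... default X" value.
        _, found, rest = side.partition("default")
        words = rest.split()
        side = words[0] if found and words else ""
    # `varies by matter` and unrecognized values fall through to None.
    return SIDE_TO_ROLE.get(side)
```

Returning `None` for anything unrecognized makes asking the fallback, so a malformed `## Side` value never turns into a silently assumed posture.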

### 2. Conflicts check

Before going further, run the conflicts step per `~/.claude/plugins/config/claude-for-legal/litigation-legal/CLAUDE.md` → Conflicts clearance.

- **Status:** `cleared | pending | not-run | waived`
- **Method:** match what `~/.claude/plugins/config/claude-for-legal/litigation-legal/CLAUDE.md` declares (`corporate-legal | outside-counsel | system-check | informal | other`). If the declared method is `informal`, say so — the record still captures that a counsel's-judgment check was the basis.
- **Cleared by:** name / team / firm
- **Cleared date:** YYYY-MM-DD
- **Checked against:** brief list of the specific names/entities run (counterparty, known affiliates, adverse counsel if known, key witnesses). A thin list is fine; an empty one is not.
- **Notes:** anything flagged but cleared (e.g., "Smith on our board sat on counterparty's board 2019–2021 — cleared as non-overlapping to this matter").

Behavior by status:

- `cleared` → proceed.
- `pending` → proceed with intake; flag prominently in `matter.md` and in the log row that conflicts are outstanding; surface again on every `/matter-update` and in `/portfolio-status` until resolved.
- `waived` → rare; requires a conflict-waiver rationale (writing the waiver is outside this skill — capture that one exists, who signed it, and where it lives).
- `not-run` → **STOP. This is a gate.** The skill will not create `matter.md`, `history.md`, or a `_log.yaml` entry until the conflicts posture is resolved. Three acceptable paths:

  **Path 1 — Run conflicts now.** Pause this intake. Clear per `~/.claude/plugins/config/claude-for-legal/litigation-legal/CLAUDE.md` Conflicts clearance. Return with `status: cleared` or `status: waived` with rationale.

  **Path 2 — Mark pending with owner + due date.** Allowed only when `~/.claude/plugins/config/claude-for-legal/litigation-legal/CLAUDE.md` Conflicts clearance declares parallel-intake acceptable. Capture: who is running conflicts, when they're expected to return, what entities they're checking. Intake proceeds; matter row carries `conflicts.status: pending`; `/portfolio-status` flags it every run; `/matter-update` re-prompts until resolved.

  **Path 3 — Bypass with documented rationale.** Only if the user explicitly acknowledges the bypass. Record in `conflicts.override`:

  ```yaml
  conflicts:
    status: not-run               # preserved as-is
    override:
      by: [user name]
      date: [YYYY-MM-DD]
      rationale: [why conflicts were bypassed — permanent record; does not auto-expire]
  ```

  This field is visible in every `/portfolio-status`, every `/matter` briefing, and every `/matter-update` until removed. The skill never removes it; only the user does, by explicitly editing `_log.yaml` after conflicts are actually cleared.

  **Do not proceed silently.** "I'll do it later" is not an acceptable response. One of Path 1/2/3 must be chosen, and the choice is captured in the record.

The skill does not decide whether a conflict exists; that is the judgment of the user or firm. This step makes sure the check happened and the record reflects it.
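
The gate logic can be sketched as two checks: whether files may be written for a given conflicts record, and whether Path 2 is available. This is an illustration: both function names are hypothetical. The `override` keys match the Path 3 fragment.

```python
def conflicts_gate(conflicts: dict, waiver_rationale: str = "",
                   waiver_signer: str = "", waiver_location: str = "") -> tuple:
    """Hypothetical helper: return (may_write_files, note)."""
    status = conflicts.get("status")
    if status == "cleared":
        return True, "proceed"
    if status == "pending":
        return True, "proceed; flag conflicts as outstanding"
    if status == "waived":
        if waiver_rationale and waiver_signer and waiver_location:
            return True, "proceed; waiver on record"
        return False, "stop: capture waiver rationale, signer, and location"
    if status == "not-run":
        # Path 3: every override field must hold a value, not merely exist.
        override = conflicts.get("override") or {}
        if all(override.get(k) for k in ("by", "date", "rationale")):
            return True, "proceed; bypass stays visible until the user removes it"
        return False, "stop: choose Path 1, 2, or 3"
    raise ValueError(f"unknown conflicts status: {status!r}")


def can_mark_pending(parallel_intake_ok: bool, owner: str,
                     due_date: str, entities: list) -> bool:
    """Hypothetical helper: Path 2 needs house permission plus all three details."""
    return bool(parallel_intake_ok and owner and due_date and entities)
```

The override check tests values rather than key presence because an ordinary log row carries `override` with `null` fields, and that must not count as a bypass.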

### 3. Source

How did this arrive?
- `demand-letter | complaint-served | subpoena | regulator-inquiry | internal-report | pre-suit-threat`
- *Seed doc opportunity:* "If you have the initiating document (complaint, demand, subpoena), attach or share the path. It sharpens the intake."

### 4. Risk triage — against house calibration

- Severity: `high | medium | low` (reference the `~/.claude/plugins/config/claude-for-legal/litigation-legal/CLAUDE.md` severity bands)
- Likelihood: `high | medium | low` (reference the `~/.claude/plugins/config/claude-for-legal/litigation-legal/CLAUDE.md` likelihood bands)
- Resulting risk rating (per the matrix): `critical | high | medium | low`
- Damages exposure range (best estimate)
- Non-monetary exposure (injunction? consent decree? publicity? precedent?)

If the risk calibration in `~/.claude/plugins/config/claude-for-legal/litigation-legal/CLAUDE.md` is thin, don't fake precision. Use the user's best judgment and note in the record that the calibration was thin.
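
A minimal sketch of the rating step as a severity-by-likelihood lookup. The cell values in `DEFAULT_MATRIX` are the default 3×3 matrix in `CLAUDE.md`, converted through its severity vocabulary map; the real matrix comes from the house calibration in `CLAUDE.md`. The name `risk_rating` is hypothetical.

```python
from typing import Optional

# Default cells from CLAUDE.md; replace with the house matrix.
DEFAULT_MATRIX = {
    # (severity, likelihood): rating
    ("high", "high"): "critical",   # Critical
    ("high", "medium"): "high",     # Priority
    ("high", "low"): "low",         # Monitor
    ("medium", "high"): "high",     # Priority
    ("medium", "medium"): "high",   # Priority
    ("medium", "low"): "medium",    # Routine
    ("low", "high"): "low",         # Monitor
    ("low", "medium"): "medium",    # Routine
    ("low", "low"): "medium",       # Routine
}


def risk_rating(severity: str, likelihood: str, matrix: dict) -> Optional[str]:
    """Hypothetical helper: house rating, or None if the cell is undefined."""
    return matrix.get((severity, likelihood))
```

A `None` result is the thin-calibration case: ask the user for a rating and note the gap instead of interpolating one.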

### 5. Materiality

Against the house thresholds in `~/.claude/plugins/config/claude-for-legal/litigation-legal/CLAUDE.md`:
- `reserved | disclosed | monitored | none`
- If `reserved`: reserve amount and whether finance has been notified
- If `disclosed`: filing and footnote location
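
One way to sketch the follow-up questions each materiality value triggers. The field names and `missing_followups` are hypothetical; the `reasoning` follow-up for `none` reflects the `matter.md` template.

```python
# Hypothetical field names for the follow-ups each value requires.
FOLLOW_UPS = {
    "reserved": ("reserve_amount", "finance_notified"),
    "disclosed": ("filing", "footnote"),
    "monitored": (),
    "none": ("reasoning",),
}


def missing_followups(materiality: str, answers: dict) -> list:
    """Hypothetical helper: follow-up fields still unanswered."""
    # Compare with None so an explicit False still counts as answered.
    return [f for f in FOLLOW_UPS[materiality] if answers.get(f) is None]
```

"Finance has not been notified" is a valid answer worth recording, which is why `False` is treated as answered.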

### 6. Outside counsel

- Firm
- Lead partner
- **Lead partner email** (used by `/oc-status` to draft status requests)
- Engagement letter status: `signed | pending | none`
- Budget authorization: amount and approver
- *Seed doc opportunity:* "Engagement letter path, if signed."

If the risk rating is `medium` or higher and no outside counsel is assigned, flag it.
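
A minimal sketch of that flag, assuming the four ratings rank `low < medium < high < critical`. The function name is hypothetical.

```python
from typing import Optional

# Assumption: ratings rank in this order, lowest first.
RISK_ORDER = ("low", "medium", "high", "critical")


def needs_counsel_flag(risk: str, firm: Optional[str]) -> bool:
    """Hypothetical helper: True when risk >= medium and no firm is assigned."""
    at_least_medium = RISK_ORDER.index(risk) >= RISK_ORDER.index("medium")
    return at_least_medium and not firm
```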

### 7. Internal owners

Using the landscape in `~/.claude/plugins/config/claude-for-legal/litigation-legal/CLAUDE.md`, ask which internal stakeholders are involved:
- Business lead
- HR partner (if employment)
- Comms contact (if reputational risk)
- CISO (if data or cyber)
- Other
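
The conditional prompts can be sketched as follows. The keys `business_lead`, `hr_partner`, and `comms_contact` match `internal_owners` in the log row; the `ciso` key, the two boolean inputs, and the function name are hypothetical.

```python
def owners_to_ask(matter_type: str, reputational_risk: bool,
                  data_or_cyber: bool) -> list:
    """Hypothetical helper: owner slots to prompt for at intake."""
    owners = ["business_lead"]  # asked on every matter
    if matter_type == "employment":
        owners.append("hr_partner")
    if reputational_risk:
        owners.append("comms_contact")
    if data_or_cyber:
        owners.append("ciso")  # hypothetical key, not in the example row
    return owners
```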

### 8. Legal hold

- Issued? If yes: date, scope, custodians (list of names).
- Next refresh date (default: six months from issuance; adjust per matter).
- If no, and litigation is active or reasonably anticipated: flag urgently; offer to run `/litigation-legal:legal-hold [slug] --issue` after intake completes.
- *Seed doc opportunity:* "Hold notice, if issued."
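
A minimal sketch of the default refresh date. It assumes "six months" means calendar months and clamps to the last day of a shorter month; both choices, and the name `next_refresh`, are assumptions for illustration.

```python
import calendar
from datetime import date


def next_refresh(issued: date, months: int = 6) -> date:
    """Hypothetical helper: issuance date plus `months` calendar months."""
    index = issued.month - 1 + months  # zero-based month count from January
    year, month = issued.year + index // 12, index % 12 + 1
    # Assumption: clamp to month end when the target month is shorter.
    day = min(issued.day, calendar.monthrange(year, month)[1])
    return date(year, month, day)


print(next_refresh(date(2026, 2, 15)))  # 2026-08-15
print(next_refresh(date(2026, 8, 31)))  # 2027-02-28
```

The first result matches `issued_date` and `next_refresh` in the example log row. Pass a different `months` value to adjust per matter.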

### 9. Key dates

- Response deadline (answer, objection, opposition)
- Next hearing / conference
- Statute of limitations cutoff (if applicable)
- Any regulatory deadlines
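
The log row holds a single `next_deadline`, which the matter-update skill describes as the new upcoming date and the matter-briefing skill shows as the immediate deadline. A minimal sketch that picks the earliest captured date on or after today; the dictionary keys and the function name are placeholders. It only picks among dates the user supplied and does not compute any deadline.

```python
from datetime import date
from typing import Optional


def pick_next_deadline(key_dates: dict, today: date) -> Optional[date]:
    """Hypothetical helper: earliest known date on or after `today`."""
    # In this helper, None marks a date that is unknown or not applicable.
    upcoming = [d for d in key_dates.values() if d is not None and d >= today]
    return min(upcoming, default=None)


# Hypothetical keys and sample dates.
dates = {
    "response": date(2026, 5, 15),
    "hearing": date(2026, 7, 1),
    "limitations": None,
}
print(pick_next_deadline(dates, date(2026, 4, 20)))  # 2026-05-15
```

Dates already in the past are skipped here, so they are worth raising with the user separately.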

### 10. Initial posture

One-paragraph theory:
- What's our story?
- What's theirs?
- What's the pivot fact?
- Initial posture: `fight | settle | investigate | wait`

## Writing the outputs

### Slug

Lowercase, hyphens, year at the end. Examples: `acme-v-us-2026`, `employment-smith-2026`, `ftc-inquiry-2026`.

Confirm slug is unique in `_log.yaml` before writing.
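
A minimal sketch of slug generation and the uniqueness check. Both function names are hypothetical. It assumes ASCII matter names and that each row in `_log.yaml` starts with a `- id:` line, so a regular expression stands in for a full YAML parse.

```python
import re


def make_slug(name: str, year: int) -> str:
    """Hypothetical helper: lowercase, hyphens, year at the end."""
    # Assumption: ASCII names; every other character run becomes one hyphen.
    base = re.sub(r"[^a-z0-9]+", "-", name.lower()).strip("-")
    suffix = f"-{year}"
    # Avoid doubling the year when the name already ends with it.
    return base if base.endswith(suffix) else base + suffix


def is_unique(slug: str, log_text: str) -> bool:
    """Hypothetical helper: True if no row in the log text uses this id."""
    # Assumption: each row begins with a `- id:` line.
    ids = re.findall(r'^[ \t]*- id:[ \t]*"?([a-z0-9-]+)', log_text, flags=re.M)
    return slug not in ids


print(make_slug("Acme v. Us 2026", 2026))  # acme-v-us-2026
print(make_slug("FTC Inquiry", 2026))      # ftc-inquiry-2026
```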

### `~/.claude/plugins/config/claude-for-legal/litigation-legal/matters/[slug]/matter.md`

```markdown
[WORK-PRODUCT HEADER — per plugin config ## Outputs — differs by role; see `## Who's using this`]

# [Matter Name]

**Slug:** [slug]
**Opened:** [YYYY-MM-DD]
**Our role:** [plaintiff/defendant/etc.]
**Status:** [status]

---

## Identification

[counterparty, jurisdiction, matter type, source]

## Conflicts

**Status:** [cleared / pending / not-run / waived]
**Method:** [corporate-legal / outside-counsel / system-check / informal / other]
**Cleared by:** [name]
**Cleared date:** [YYYY-MM-DD]
**Checked against:** [entities run]
**Notes:** [any flags cleared, waiver reference if applicable]

## Risk triage

**Severity:** [band] — [why, with reference to house severity definitions]
**Likelihood:** [band] — [why]
**Risk rating:** [high/medium/low/critical]
**Exposure:** [dollar range + non-monetary]

## Materiality

[reserved/disclosed/monitored/none — with reserve amount, disclosure location, or reasoning if "none"]

## Outside counsel

[firm, lead, engagement status, budget]

## Internal owners

[stakeholders and why each is involved]

## Legal hold

[status, date, scope]

## Key dates

[list]

## Initial theory

[one paragraph: our story, their story, pivot fact, initial posture] `[SME VERIFY — theory at intake is a working hypothesis; confirm with outside counsel before any filing or material communication that assumes this framing]`

## Open questions

[anything not yet known that matters — e.g., "insurance tender pending", "unclear whether we have coverage for X"]

---

## Seed documents

| Doc | Path / pointer |
|---|---|
| [e.g., complaint] | [path or "not yet shared"] |
```

### `~/.claude/plugins/config/claude-for-legal/litigation-legal/matters/[slug]/history.md`

Seed the history file with the intake as its first entry:

```markdown
# History: [Matter Name]

Append-only event log. Most recent at top.

---

## [YYYY-MM-DD] — Matter opened

[Source, who brought it in, initial triage summary, outside counsel assigned, legal hold issued yes/no.]
```
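
"Append-only" with "most recent at top" means later entries go directly under the `---` rule while existing entries stay untouched. A minimal sketch of that insertion, assuming the file keeps this template's single header rule; `add_entry` is a hypothetical name.

```python
def add_entry(history: str, day: str, title: str, body: str) -> str:
    """Hypothetical helper: insert a new entry above all existing ones."""
    # Assumption: the first `---` line separates the header from the entries.
    head, rule, entries = history.partition("\n---\n")
    if not rule:
        raise ValueError("history.md is missing its header rule")
    # \u2014 reproduces the dash used in the template's entry heading.
    entry = f"\n## {day} \u2014 {title}\n\n{body}\n"
    return head + rule + entry + entries
```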

### Append to `~/.claude/plugins/config/claude-for-legal/litigation-legal/matters/_log.yaml`

Add a row per the schema. Example:

```yaml
- id: acme-v-us-2026
  name: "Acme Corp v. Company"
  type: contract
  role: defendant
  counterparty: "Acme Corp"
  jurisdiction: "N.D. Cal."
  # status is derived from source:
  #   source: pre-suit-threat | demand-letter           → status: threatened
  #   source: complaint-served | subpoena | regulator-inquiry → status: active
  #   source: internal-report                           → status: threatened (default) or active if formal process has started
  status: active
  stage: pleadings
  source: complaint-served
  outside_counsel:
    firm: "Wilson Sonsini"
    lead: "J. Reyes"
    email: "jreyes@wsgr.example.com"
    engagement: signed
  conflicts:
    status: cleared
    method: corporate-legal
    cleared_by: "K. Patel"
    cleared_date: 2026-04-20
    override:                   # populated only on Path 3 bypass
      by: null
      date: null
      rationale: null
  risk: high
  materiality: reserved
  exposure_range: "$2M–$5M"
  internal_owners:
    business_lead: "Jane Smith"
    hr_partner: null
    comms_contact: null
  legal_hold:
    issued: true
    issued_date: 2026-02-15
    scope: "Sales org 2023–2026"
    custodians: ["Jane Smith", "R. Chen", "T. Patel"]
    last_refresh: 2026-02-15
    next_refresh: 2026-08-15
    released: null
  related_matters: []
  opened: 2026-04-20
  next_deadline: 2026-05-15
  last_updated: 2026-04-20
  path: matters/acme-v-us-2026/
```
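
The status rules in the row's comments can be sketched as a small function. The source-to-status mapping is taken from those comments; the function name and the `formal_process_started` parameter are hypothetical.

```python
def derive_status(source: str, formal_process_started: bool = False) -> str:
    """Hypothetical helper: initial `status` for a given `source`."""
    if source in ("pre-suit-threat", "demand-letter"):
        return "threatened"
    if source in ("complaint-served", "subpoena", "regulator-inquiry"):
        return "active"
    if source == "internal-report":
        # Defaults to threatened unless formal process has started.
        return "active" if formal_process_started else "threatened"
    raise ValueError(f"unknown source: {source!r}")
```

Raising on an unknown source keeps a typo from producing a row the status rollup would miscount.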

## Confirm before writing

Show the user the row and the `matter.md` content:

> Here's what I'll write. Flag anything wrong or thin before I commit.

## Close with the next-steps decision tree

End with the next-steps decision tree per CLAUDE.md `## Outputs`. Customize the options to what this skill just produced — the five default branches (draft the X, escalate, get more facts, watch and wait, something else) are a starting point, not a lock-in. The tree is the output; the lawyer picks.

## What this skill does not do

- **Run the conflicts check itself.** It records the result, status, method, and the entities checked. The actual clearance happens in whatever system (or judgment) the house practice profile declares. If the user says "cleared," the skill takes that at face value and captures the metadata.
- **Decide the initial theory.** It captures what the user says; it doesn't invent one.
- **Issue the legal hold.** It flags the hold if missing; the user issues it.
