---
name: matter-update
description: Append a dated event to a matter's history file and refresh the log row — captures new developments, status changes, risk re-assessments, deadline shifts, and settlement authority changes. Use when the user wants to log an update on a matter, note a development, or record a status change against the portfolio.
argument-hint: "[slug] [brief event description]"
---

# /matter-update

1. Follow the workflow and reference below.
2. Confirm the slug exists in both `~/.claude/plugins/config/claude-for-legal/litigation-legal/matters/` and `_log.yaml`.
3. Prompt for event type, date (default today), summary, and any log field updates (risk change, status change, next deadline shift, materiality reclassification).
4. Show the history entry and the `_log.yaml` diff, and wait for confirmation before writing anything.
5. Add the dated entry, newest first, to `~/.claude/plugins/config/claude-for-legal/litigation-legal/matters/[slug]/history.md`.
6. Update `_log.yaml`: set `last_updated` to today and apply any field updates.

---

# Matter Update

## Purpose

The portfolio only stays useful if it stays current. This skill makes logging an update cheap — two minutes of structured capture, no freeform drift.

## Load context

- `~/.claude/plugins/config/claude-for-legal/litigation-legal/matters/_log.yaml` — find the row
- `~/.claude/plugins/config/claude-for-legal/litigation-legal/matters/[slug]/history.md` — append target
- `~/.claude/plugins/config/claude-for-legal/litigation-legal/matters/[slug]/matter.md` — reference (don't rewrite)
- `~/.claude/plugins/config/claude-for-legal/litigation-legal/CLAUDE.md` — risk calibration (if re-assessing risk)

**Conflicts gate — unbypassable.** Before logging an update, check `_log.yaml` for the matter slug. If the matter is not in `_log.yaml`, refuse and route:

> "I don't see [matter slug] in the matter log. Run `/litigation-legal:matter-intake` first so the conflicts check runs and the matter workspace exists. I won't append history to an unmanaged matter — the conflicts check is the gate, and there's no `history.md` to append to until the matter is intaken."
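
A minimal sketch of the gate as a hard stop, with the `_log.yaml` rows already parsed and passed in as a dictionary keyed by matter slug. The names `require_matter` and `UnmanagedMatterError` are hypothetical.

```python
from pathlib import Path


class UnmanagedMatterError(Exception):
    """Hypothetical error type: the matter has not been through intake."""


def require_matter(rows_by_slug: dict, matters_dir: Path, slug: str) -> dict:
    """Return the log row for `slug`, or refuse if the matter is unmanaged."""
    row = rows_by_slug.get(slug)
    history = matters_dir / slug / "history.md"
    # Refuse unless both the log row and the history file exist.
    if row is None or not history.is_file():
        raise UnmanagedMatterError(
            f"I don't see {slug} in the matter log. "
            "Run /litigation-legal:matter-intake first."
        )
    return row
```

The function takes no override argument, so a caller has no flag to pass that skips the check.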

## Input

Slug (required). If not provided, ask for it and offer a short list of recently updated matters to pick from.
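
One way to build that pick list is to sort the log rows by `last_updated`. This sketch takes the parsed rows as a dictionary keyed by matter slug and assumes `YYYY-MM-DD` dates; the helper name `recent_slugs` and the limit of five are illustrative choices.

```python
def recent_slugs(rows_by_slug: dict, limit: int = 5) -> list:
    """Return up to `limit` slugs, most recently updated first (hypothetical helper)."""
    # Assumption: last_updated is a date or a YYYY-MM-DD string; both sort
    # chronologically as strings. Rows with no date sort last.
    ordered = sorted(
        rows_by_slug,
        key=lambda slug: str(rows_by_slug[slug].get("last_updated") or ""),
        reverse=True,
    )
    return ordered[:limit]
```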

## The update

### 1. Event type

Offer categories:

- **Procedural** — motion filed/received, order issued, hearing held, deadline set
- **Discovery** — production made/received, depositions taken, subpoena served
- **Substantive** — new facts, key document surfaced, ruling on merits
- **Strategy** — posture shift, settlement offer made/received, authority update
- **Risk re-assessment** — severity or likelihood changed
- **Stakeholder** — new person looped in, outside counsel change
- **Administrative** — engagement letter executed, budget adjusted, hold refreshed

Accept a freeform event type if none of these fits.

### 2. Date

Default today. Accept an override (e.g., capturing an event from last week).
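
A minimal sketch of the default-or-override rule, assuming the override arrives in the same `YYYY-MM-DD` form the history headings use. The name `event_date` and its `today` parameter are hypothetical.

```python
from datetime import date
from typing import Optional


def event_date(override: Optional[str] = None, today: Optional[date] = None) -> date:
    """Return the override date if one was given, otherwise today (hypothetical helper)."""
    if override and override.strip():
        # Assumption: YYYY-MM-DD input; an unparseable date raises ValueError.
        return date.fromisoformat(override.strip())
    return today or date.today()
```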

### 3. Summary

One-paragraph narrative: what happened, what it means, and any immediate implication.

### 4. Log field changes

Walk through potentially affected fields:

- `status`: has the matter moved to a new phase (e.g., pleadings → fact discovery)?
- `stage`: has the substage changed?
- `risk`: is a reassessment required?
- `materiality`: any change (new facts might trigger reserve or disclosure)?
- `exposure_range`: does new information change the range?
- `next_deadline`: is there a new upcoming date?
- `outside_counsel`: any change?
- `internal_owners`: anyone added or removed?
- `legal_hold`: refreshed, expanded, or released?

Only prompt for fields likely affected by the event type. Procedural updates usually touch `stage` and `next_deadline` only; a settlement offer might touch `materiality`, `exposure_range`, `status`.
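
The selection can be sketched as a lookup from event type to fields. The Procedural and Strategy rows follow the two examples in the text; every other row, the freeform fallback, and the names `LIKELY_FIELDS` and `fields_to_prompt` are assumptions to adjust.

```python
ALL_FIELDS = [
    "status", "stage", "risk", "materiality", "exposure_range",
    "next_deadline", "outside_counsel", "internal_owners", "legal_hold",
]

# Hypothetical mapping: only the first two rows come from the skill text.
LIKELY_FIELDS = {
    "Procedural": {"stage", "next_deadline"},
    "Strategy": {"materiality", "exposure_range", "status"},
    # Assumed rows:
    "Discovery": {"stage", "next_deadline"},
    "Substantive": {"risk", "materiality", "exposure_range"},
    "Risk re-assessment": {"risk", "materiality", "exposure_range"},
    "Stakeholder": {"outside_counsel", "internal_owners"},
    "Administrative": {"legal_hold"},
}


def fields_to_prompt(event_type: str) -> list:
    """Return the fields to ask about, in the order the skill lists them."""
    # Assumption: a freeform event type falls back to asking about every field.
    wanted = LIKELY_FIELDS.get(event_type, set(ALL_FIELDS))
    return [field for field in ALL_FIELDS if field in wanted]
```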

### 4pre. Settlement-acceptance gate

This gate applies when a Strategy update is a **settlement acceptance**: the company is accepting a settlement offer, executing a settlement agreement, or authorizing acceptance in principle, not merely logging an offer made or received. In that case, read `## Who's using this` in `~/.claude/plugins/config/claude-for-legal/litigation-legal/CLAUDE.md`. If the Role is Non-lawyer, ask:

> Accepting a settlement has legal consequences — it resolves claims, typically requires a release, and can affect insurance, tax, and related matters. Have you reviewed this with an attorney? If yes, proceed. If no, here's a brief to bring to them:
>
> [Generate a 1-page summary: the matter, proposed settlement terms (dollar, structural, release scope, confidentiality, non-disparagement), exposure at stake, authority ladder status (see `~/.claude/plugins/config/claude-for-legal/litigation-legal/CLAUDE.md` settlement authority), what could go wrong, what to ask the attorney before accepting.]
>
> If you need to find a licensed attorney, solicitor, barrister, or other authorised legal professional in your jurisdiction: your professional regulator's referral service is the fastest starting point (state bar in the US, SRA/Bar Standards Board in England & Wales, Law Society in Scotland/NI/Ireland/Canada/Australia, or your jurisdiction's equivalent).

Without an explicit yes, do not log the acceptance or change `materiality` because of it. Logging offers or counters does not trigger the gate; only acceptance does.
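
The gate reduces to a small decision rule. The attorney-review question is required for the Non-lawyer role; the name `may_log` is hypothetical.

```python
from typing import Optional


def may_log(is_acceptance: bool, role: str,
            attorney_reviewed: Optional[bool]) -> bool:
    """Return True if the settlement event may be written (hypothetical helper)."""
    # Offers and counters are never gated.
    if not is_acceptance:
        return True
    # The gate applies when the Role is Non-lawyer.
    normalized = role.strip().lower()
    if not normalized.startswith("non-lawyer"):
        return True
    # Only an explicit yes passes; None (no answer) and False both block.
    return attorney_reviewed is True
```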

### 4a. Materiality trigger — explicit prompt

Certain event types force a materiality re-check. When the event type is in this list, **always prompt** — don't let the user move on without an explicit answer:

| Event type | Materiality trigger prompt |
|---|---|
| Substantive (new facts, key document, merits ruling) | "This event is substantive. Does it push `materiality`? Current: `[current]`. Options: `reserved / disclosed / monitored / none`. Change?" |
| Strategy (posture shift, settlement offer made or received) | "Settlement activity often triggers materiality reclassification. Current: `[current]`. If the offer, counter, or acceptance moves exposure or shifts from contested to probable-and-estimable, reclassify." |
| Risk re-assessment (severity or likelihood changed) | "Risk moved. Materiality should track. Current: `[current]`. Reclassify?" |
| Regulatory / enforcement development | "Regulator action (subpoena, CID, enforcement notice) usually triggers disclosure analysis. Current: `[current]`. Change?" |

Acceptable answers include `no change` — but `no change` must be explicit, not implied by silence. Capture in the history entry:

```markdown
**Materiality check:** [no change / changed from X to Y]
**Reasoning:** [one sentence]
```

If materiality moves to `reserved` or `disclosed`, and the matter did not previously carry a reserve or disclosure, flag the event as requiring finance / audit-committee notification per `~/.claude/plugins/config/claude-for-legal/litigation-legal/CLAUDE.md` materiality thresholds.
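
A minimal sketch of how the answer could be validated and the notification flag derived. It assumes the current `materiality` value stands in for whether the matter "previously" carried a reserve or disclosure, and it leaves out the thresholds in `CLAUDE.md`; the name `record_materiality` is hypothetical.

```python
from typing import Optional, Tuple

MATERIALITY_VALUES = {"reserved", "disclosed", "monitored", "none"}
NOTIFY_VALUES = {"reserved", "disclosed"}


def record_materiality(current: str, answer: Optional[str]) -> Tuple[str, str, bool]:
    """Return (new value, history text, needs finance / audit-committee notice)."""
    choice = (answer or "").strip().lower()
    if choice == "no change" or choice == current:
        return current, "no change", False
    # Silence or an unknown value is not an answer, so the caller must re-prompt.
    if choice not in MATERIALITY_VALUES:
        raise ValueError("An explicit materiality answer is required.")
    # Assumption: the current value shows whether a reserve or disclosure existed.
    notify = choice in NOTIFY_VALUES and current not in NOTIFY_VALUES
    return choice, f"changed from {current} to {choice}", notify
```

Under this reading, `monitored` to `reserved` raises the flag, while `reserved` to `disclosed` does not, because the matter already carried a reserve.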

### 5. Seed doc prompt (optional)

If the update references a document (order, filing, correspondence), ask whether there's a path to link. Don't press if the user has none.

## Writing

### Append to `~/.claude/plugins/config/claude-for-legal/litigation-legal/matters/[slug]/history.md`

Entries run newest first: insert the new entry directly under the `---` that follows the header, not at the end of the file.

```markdown
## [YYYY-MM-DD] — [Event type]: [short title]

[Paragraph summary.]

**Fields changed:**
- [field]: [old → new]
- [field]: [old → new]

**Related doc:** [path, if provided]
```

If no fields changed, omit the "Fields changed" block. If the step 4a prompt fired, include its "Materiality check" and "Reasoning" lines in the entry.
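
A minimal sketch of rendering the template and placing it newest first. It assumes `history.md` has no YAML front matter (so the first `---` closes the header), that the materiality lines sit after the changed fields, and that the "Related doc" line is dropped when no path is given; both function names are hypothetical.

```python
from typing import Optional


def render_entry(day: str, event_type: str, title: str, summary: str,
                 changes: Optional[dict] = None,
                 materiality: Optional[tuple] = None,
                 doc: Optional[str] = None) -> str:
    """Build one history entry; `changes` maps field -> (old, new)."""
    parts = [f"## {day} \u2014 {event_type}: {title}", summary]
    if changes:  # Omit the block entirely when no fields changed.
        rows = [f"- {f}: {old} \u2192 {new}" for f, (old, new) in changes.items()]
        parts.append("\n".join(["**Fields changed:**", *rows]))
    if materiality:  # Assumed placement; a (check, reasoning) pair.
        check, reasoning = materiality
        parts.append(f"**Materiality check:** {check}\n**Reasoning:** {reasoning}")
    if doc:  # Assumption: skip the line when no path was provided.
        parts.append(f"**Related doc:** {doc}")
    return "\n\n".join(parts)


def insert_newest_first(history: str, entry: str) -> str:
    """Place `entry` directly under the first `---` line, above older entries."""
    lines = history.splitlines(keepends=True)
    for i, line in enumerate(lines):
        # Assumption: no front matter, so the first rule closes the header.
        if line.strip() == "---":
            head = "".join(lines[: i + 1]).rstrip("\n")
            rest = "".join(lines[i + 1 :]).lstrip("\n")
            return f"{head}\n\n{entry}\n\n{rest}".rstrip("\n") + "\n"
    raise ValueError("No '---' header rule found in history.md.")
```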

### Update `~/.claude/plugins/config/claude-for-legal/litigation-legal/matters/_log.yaml`

- Apply any field changes.
- Set `last_updated: [today]` (or the event date if the user overrode — the log tracks when the record was last touched).
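
The row update can be sketched as a pure function, so nothing on disk changes before the user confirms. It assumes the row is a parsed dictionary and sets `last_updated` to today, or to the event date if the user overrode it; YAML loading and dumping are left out, and `apply_update` is a hypothetical name.

```python
from datetime import date
from typing import Optional, Tuple


def apply_update(row: dict, changes: dict, today: date,
                 event_date: Optional[date] = None) -> Tuple[dict, dict]:
    """Return (updated copy of the row, {field: (old, new)} for real changes)."""
    # Keep only fields whose value differs, for the "Fields changed" block.
    diff = {
        field: (row.get(field), new)
        for field, new in changes.items()
        if row.get(field) != new
    }
    # last_updated is today, or the event date if the user overrode the date.
    updated = {**row, **changes, "last_updated": (event_date or today).isoformat()}
    return updated, diff
```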

## Confirm

Before writing either file, show the user the history entry and the YAML diff, then ask:

> Here's what I'll append and update. Good to commit?
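
A minimal sketch of preview-then-write using the standard library's `difflib`. It assumes the new text of each file has already been prepared in memory and that only `y` or `yes` counts as approval; `commit_if_approved` and its `ask` callback are hypothetical.

```python
import difflib
from pathlib import Path
from typing import Callable, Dict


def preview(path: Path, new_text: str) -> str:
    """Return a unified diff between the file on disk and the proposed text."""
    old_text = path.read_text(encoding="utf-8")
    return "".join(difflib.unified_diff(
        old_text.splitlines(keepends=True),
        new_text.splitlines(keepends=True),
        fromfile=str(path),
        tofile=str(path),
    ))


def commit_if_approved(pending: Dict[Path, str], ask: Callable[[str], str]) -> bool:
    """Show every diff, then write the files only on an explicit yes."""
    for path, text in pending.items():
        print(preview(path, text))
    reply = ask("Here's what I'll append and update. Good to commit? ")
    # Assumption: anything other than y/yes leaves the files untouched.
    if reply.strip().lower() not in {"y", "yes"}:
        return False
    for path, text in pending.items():
        path.write_text(text, encoding="utf-8")
    return True
```

In a terminal, the built-in `input` can serve as `ask`.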

## What this skill does not do

- Edit past history entries. Corrections are new entries that reference and correct prior ones.
- Silently change the log. Every field change is shown to the user before it is written.
- Decide whether a new development warrants a reserve or disclosure. It surfaces the question ("This might push materiality. Want to reclassify?") and the user answers.
