---
name: matter-workspace
description: Manage matter workspaces for multi-client practices — create, list, switch, close, or detach the active matter. Use when the user wants to create a new matter workspace, switch the active matter, list matters, archive a matter, or work at practice-level only without an active matter.
argument-hint: "<new | list | switch | close | none> [slug]"
---

# /matter-workspace

Practitioners work across multiple clients and matters. A matter workspace keeps one client or engagement's context separate from every other. This command manages those workspaces.

## Subcommands

- `/litigation-legal:matter-workspace new <slug>` — create a new matter workspace, run a short intake, write `matter.md`
- `/litigation-legal:matter-workspace list` — list matters with status and active flag
- `/litigation-legal:matter-workspace switch <slug>` — set the active matter
- `/litigation-legal:matter-workspace close <slug>` — archive a matter (move to `~/.claude/plugins/config/claude-for-legal/litigation-legal/matters/_archived/`, never delete)
- `/litigation-legal:matter-workspace none` — detach from any active matter, work at practice-level only

Note: `/litigation-legal:matter-briefing [slug]` (no subcommand) is a separate command that produces a briefing on a specific matter — useful for in-house portfolio review. Matter workspace management lives here.

## Instructions

1. Read `~/.claude/plugins/config/claude-for-legal/litigation-legal/CLAUDE.md` — confirm the `## Matter workspaces` section is populated. If `Enabled` is `✗`, tell the user: "Matter workspaces are off — you're configured as an in-house practice with one client, so the plugin works from practice-level context automatically. If you actually work across multiple clients, re-run `/litigation-legal:cold-start-interview --redo` and select a private-practice setting. Otherwise, you don't need `/matter-workspace` at all." Don't error — the disabled state is the expected one for in-house users.
2. Follow the workflow and reference below.
3. Dispatch on the first token of `$ARGUMENTS`:
   - `new` → run the intake interview, write `~/.claude/plugins/config/claude-for-legal/litigation-legal/matters/<slug>/matter.md`, seed `history.md` and `notes.md`.
   - `list` → enumerate `~/.claude/plugins/config/claude-for-legal/litigation-legal/matters/*/matter.md`, print a table, mark the active matter.
   - `switch` → update the `Active matter:` line in the practice-level CLAUDE.md.
   - `close` → log the close date in `history.md`, then move `~/.claude/plugins/config/claude-for-legal/litigation-legal/matters/<slug>/` to `~/.claude/plugins/config/claude-for-legal/litigation-legal/matters/_archived/<slug>/`.
   - `none` → set `Active matter:` to `none — practice-level context only`.
4. Show the user what will change and get confirmation before writing.
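The enabled check and the dispatch step can be sketched as follows. This is a minimal sketch that takes the `Enabled` flag as already read from the practice-level CLAUDE.md; the `dispatch` helper and the `explain-disabled` action name are hypothetical.

```python
from typing import Optional, Tuple

SUBCOMMANDS = {"new", "list", "switch", "close", "none"}
NEEDS_SLUG = {"new", "switch", "close"}


def dispatch(enabled: bool, arguments: str) -> Tuple[str, Optional[str]]:
    """Hypothetical helper: return (action, slug) without writing anything."""
    # `enabled` is False when `Enabled` is `✗` in the profile.
    if not enabled:
        # Disabled is an expected state, so it is a normal result, not an error.
        return "explain-disabled", None

    tokens = arguments.split()
    if not tokens or tokens[0] not in SUBCOMMANDS:
        raise ValueError("usage: <new | list | switch | close | none> [slug]")

    action = tokens[0]
    if action in NEEDS_SLUG:
        if len(tokens) < 2:
            raise ValueError(f"`{action}` needs a slug")
        return action, tokens[1]
    return action, None
```

Keeping dispatch free of writes leaves room for the confirmation in step 4 before anything touches disk.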

## Notes

- The skill never reads across matters unless `Cross-matter context` is `on` in the practice-level CLAUDE.md.
- Archiving is not deletion — closed matters remain readable for retention/conflicts purposes.
- Slugs are lowercase with hyphens. If a slug is reused across archived and active, the archived one is preserved under `_archived/<slug>/`.

---

# Matter Workspace

Multi-client practitioners (private practice: solo, small firm, large firm) work across many matters. Context from one must not leak into another. This skill is the thin file-management layer that keeps matters separate.

**Default state is off.** In-house users never see this; they work from practice-level context only. Matter workspaces turn on at cold-start for private-practice users, or when the user edits `## Matter workspaces` in the practice-level CLAUDE.md. If `Enabled` is `✗`, no subcommand runs; the skill instead explains the disabled state and suggests `/litigation-legal:cold-start-interview --redo` for users who actually need matter isolation.

## Storage layout

All matter data lives under:

```
~/.claude/plugins/config/claude-for-legal/litigation-legal/
├── CLAUDE.md                       # practice-level profile
└── matters/
    ├── <slug>/
    │   ├── matter.md               # client, counterparty, matter type, key facts, overrides
    │   ├── history.md              # dated log of events, decisions, drafts, reviews
    │   ├── notes.md                # free-form working notes
    │   └── outputs/                # skill outputs for this matter (optional subfolder)
    └── _archived/
        └── <slug>/                 # closed matters — readable but not active
```

Slugs are lowercase with hyphens. Examples: `acme-msa-2026`, `zenith-renewal`, `vendor-xyz-nda`.
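One way to tie the slug rule to the layout is sketched here. The pattern allows lowercase letters, hyphens, and digits (as in `acme-msa-2026`), and `matter_dir` is a hypothetical helper; `root` stands for the `litigation-legal/` config folder.

```python
import re
from pathlib import Path

# Lowercase letters, digits, and hyphens.
SLUG_RE = re.compile(r"[a-z0-9-]+")


def matter_dir(root: Path, slug: str, archived: bool = False) -> Path:
    """Hypothetical helper: map a slug to its active or archived folder."""
    if not SLUG_RE.fullmatch(slug):
        raise ValueError(f"invalid slug: {slug!r}")
    matters = root / "matters"
    if archived:
        return matters / "_archived" / slug
    return matters / slug
```

A pattern like this also rejects `_archived` and path fragments such as `../other`, so a slug cannot collide with the archive folder or point outside `matters/`.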

## Active matter is in the practice CLAUDE.md

The `Active matter:` line under `## Matter workspaces` in the practice-level CLAUDE.md is the single source of truth. Switching a matter edits that line. No separate state file.
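Reading the active matter then amounts to parsing that one line. A minimal sketch, using the `Active matter: <slug>` form that `switch` writes; `active_matter` is a hypothetical helper name.

```python
import re
from typing import Optional

# The detached value used by `none` and `close` (\u2014 is the dash character).
DETACHED = "none \u2014 practice-level context only"


def active_matter(profile_text: str) -> Optional[str]:
    """Hypothetical helper: return the active slug, or None when detached."""
    # Limit the search to the `## Matter workspaces` section.
    section = re.search(
        r"^## Matter workspaces[ \t]*\n(.*?)(?=^## |\Z)",
        profile_text,
        flags=re.MULTILINE | re.DOTALL,
    )
    if section is None:
        raise ValueError("`## Matter workspaces` section not found")

    # `switch` writes the line as `Active matter: <slug>`.
    line = re.search(
        r"^Active matter:[ \t]*(.+?)[ \t]*$", section.group(1), flags=re.MULTILINE
    )
    if line is None:
        raise ValueError("`Active matter:` line not found")

    value = line.group(1)
    return None if value == DETACHED else value
```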

## Subcommand logic

### `new <slug>`

1. Confirm that neither `matters/<slug>/` nor `matters/_archived/<slug>/` already exists. If either does, ask the user to pick a different slug.
2. Run the intake interview:
   - **Client** (the party we represent, or the internal business unit if in-house)
   - **Counterparty** (the other side — may be multiple)
   - **Matter type** (read the plugin's practice profile for typical categories; for litigation-legal: contract dispute | employment | IP | regulatory / investigation | product liability | class action | other)
   - **Confidentiality level** (standard | heightened | clean-team; `heightened` calls for extra care when cross-matter context is on)
   - **Key facts** (2–5 sentences: what this matter is about, who the stakeholders are, what's at stake)
   - **Matter-specific overrides to the practice playbook** (e.g., "client requires a 24-month limitation-of-liability (LoL) cap, not 12", "counterparty is a strategic partner, so use a relationship-preserving tone")
   - **Related matters** (slugs of any connected matters)
3. Write `matters/<slug>/matter.md` using the template below.
4. Seed `matters/<slug>/history.md` with a single "Opened" entry.
5. Create an empty `matters/<slug>/notes.md`.
6. Do **not** auto-switch to the new matter. Ask: "Want to switch to `<slug>` now? (`/litigation-legal:matter-workspace switch <slug>`)"
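The file operations in steps 1 and 3–5 might look like this sketch. It assumes the intake interview has already produced the filled-in `matter.md` text; `create_matter` and its parameters are hypothetical names.

```python
from datetime import date
from pathlib import Path

DASH = "\u2014"  # dash character used in the history.md seed headings


def create_matter(
    root: Path, slug: str, client: str, description: str, matter_md: str, today: date
) -> Path:
    """Hypothetical helper: create the matter folder and its three files."""
    matters = root / "matters"
    folder = matters / slug
    # Step 1: refuse a slug used by an active or an archived matter.
    if folder.exists() or (matters / "_archived" / slug).exists():
        raise FileExistsError(f"slug {slug!r} is taken; pick a different one")

    folder.mkdir(parents=True)
    # Step 3: matter_md is assumed to be the completed template.
    (folder / "matter.md").write_text(matter_md, encoding="utf-8")
    # Step 4: seed the history with a single "opened" entry.
    history = (
        f"# History: {client} {DASH} {description}\n\n"
        "Append-only event log. Most recent at top.\n\n"
        "---\n\n"
        f"## {today.isoformat()} {DASH} Matter opened\n\n"
        f"Intake completed. Slug: `{slug}`. Status: active.\n"
    )
    (folder / "history.md").write_text(history, encoding="utf-8")
    # Step 5: empty working notes.
    (folder / "notes.md").touch()
    return folder
```

The function never opens the practice-level CLAUDE.md, which is how it honors the no-auto-switch rule in step 6.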

### `list`

Enumerate `matters/*/matter.md`. Read each file's front-matter or first few lines to extract status. Print a table:

| Slug | Client | Matter type | Status | Opened | Active |
|---|---|---|---|---|---|

Mark the currently active matter with `*`. If any matters exist in `_archived/*`, list them under a separate "Archived" heading.
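A possible rendering of that table, assuming each `matter.md` follows the template's `**Label:** value` fields and `## Matter type` section; the helper names are hypothetical.

```python
import re
from pathlib import Path
from typing import List, Optional

HEADER = [
    "| Slug | Client | Matter type | Status | Opened | Active |",
    "|---|---|---|---|---|---|",
]


def field(text: str, label: str) -> str:
    """Read a `**Label:** value` line; empty string if absent."""
    m = re.search(rf"^\*\*{label}:\*\*[ \t]*(.*)$", text, flags=re.MULTILINE)
    return m.group(1).strip() if m else ""


def matter_type(text: str) -> str:
    """Read the first non-blank line under `## Matter type`."""
    m = re.search(r"^## Matter type\s+([^#\n].*)$", text, flags=re.MULTILINE)
    return m.group(1).strip() if m else ""


def rows(folder: Path, active: Optional[str]) -> List[str]:
    """One table row per `<slug>/matter.md` directly under folder."""
    out = []
    for path in sorted(folder.glob("*/matter.md")):
        text = path.read_text(encoding="utf-8")
        slug = path.parent.name
        cells = [slug, field(text, "Client"), matter_type(text),
                 field(text, "Status"), field(text, "Opened"),
                 "*" if slug == active else ""]
        out.append("| " + " | ".join(cells) + " |")
    return out


def list_matters(root: Path, active: Optional[str]) -> str:
    """Hypothetical helper: open matters first, then any archived ones."""
    lines = HEADER + rows(root / "matters", active)
    archived = rows(root / "matters" / "_archived", None)
    if archived:
        lines += ["", "Archived", ""] + HEADER + archived
    return "\n".join(lines)
```

The `*/matter.md` glob matches only one folder level, so archived matters stay out of the first table without a special case.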

### `switch <slug>`

1. Confirm `matters/<slug>/matter.md` exists. If not, offer `/litigation-legal:matter-workspace new <slug>`.
2. Edit the `Active matter:` line in the practice-level CLAUDE.md to `Active matter: <slug>`.
3. Show the user the `matter.md` summary so they can confirm they're on the right matter.
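These three steps can be sketched as one function. It assumes the profile holds a single plain `Active matter:` line and that the user has already confirmed the change; `switch_matter` is a hypothetical name.

```python
import re
from pathlib import Path


def switch_matter(root: Path, slug: str) -> str:
    """Hypothetical helper: set the active matter and return its matter.md."""
    matter_md = root / "matters" / slug / "matter.md"
    if not matter_md.is_file():
        # The caller would offer the `new` subcommand at this point.
        raise FileNotFoundError(f"no matter {slug!r}; offer `new {slug}`")

    profile = root / "CLAUDE.md"
    # Assumption: the first plain `Active matter:` line is the one to edit.
    updated, count = re.subn(
        r"^Active matter:.*$",
        lambda _match: f"Active matter: {slug}",
        profile.read_text(encoding="utf-8"),
        count=1,
        flags=re.MULTILINE,
    )
    if count == 0:
        raise ValueError("`Active matter:` line not found")
    profile.write_text(updated, encoding="utf-8")

    # Returned so the caller can show the user a summary.
    return matter_md.read_text(encoding="utf-8")
```

Because the existence check looks only in `matters/<slug>/`, an archived matter cannot be made active this way.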

### `close <slug>`

1. Confirm `matters/<slug>/` exists.
2. Add a "Closed" entry with today's date above the existing entries in `matters/<slug>/history.md` (the log is most recent first).
3. Move `matters/<slug>/` → `matters/_archived/<slug>/`.
4. If the closed matter was the active matter, set `Active matter:` to `none — practice-level context only`.
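A sketch of the close sequence, assuming `history.md` keeps the seed's `---` separator and the profile uses a plain `Active matter:` line. The entry wording and the `close_matter` name are hypothetical.

```python
import re
from datetime import date
from pathlib import Path

DETACHED = "none \u2014 practice-level context only"


def close_matter(root: Path, slug: str, today: date) -> Path:
    """Hypothetical helper: log the close, archive the folder, detach if active."""
    src = root / "matters" / slug
    dst = root / "matters" / "_archived" / slug
    if not src.is_dir():
        raise FileNotFoundError(f"no matter {slug!r}")
    if dst.exists():
        # Never overwrite an archived matter.
        raise FileExistsError(f"{slug!r} is already archived")

    # The log is most recent first, so the entry goes right after `---`.
    history = src / "history.md"
    head, sep, entries = history.read_text(encoding="utf-8").partition("\n---\n")
    if not sep:
        raise ValueError("history.md is missing its `---` separator")
    entry = f"\n## {today.isoformat()} \u2014 Matter closed\n\nArchived.\n"
    history.write_text(head + sep + entry + entries, encoding="utf-8")

    # Move the folder; nothing is deleted.
    dst.parent.mkdir(exist_ok=True)
    src.rename(dst)

    # Rewrites the line only when it names the matter just closed.
    profile = root / "CLAUDE.md"
    updated = re.sub(
        rf"^Active matter:[ \t]*{re.escape(slug)}[ \t]*$",
        lambda _match: f"Active matter: {DETACHED}",
        profile.read_text(encoding="utf-8"),
        flags=re.MULTILINE,
    )
    profile.write_text(updated, encoding="utf-8")
    return dst
```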

### `none`

Confirm with the user, then set `Active matter:` in the practice-level CLAUDE.md to `none — practice-level context only`.
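This is the smallest write, so it is a convenient place to sketch confirm-before-writing. The `confirm` callback is a hypothetical stand-in for asking the user, the unified diff is one assumed way to present the change, and the `Active matter:` line is assumed to be plain text.

```python
import difflib
import re
from pathlib import Path
from typing import Callable

DETACHED = "none \u2014 practice-level context only"


def detach(profile: Path, confirm: Callable[[str], bool]) -> bool:
    """Hypothetical helper: return True only if the change was written."""
    old = profile.read_text(encoding="utf-8")
    new, count = re.subn(
        r"^Active matter:.*$",
        lambda _match: f"Active matter: {DETACHED}",
        old,
        count=1,
        flags=re.MULTILINE,
    )
    if count == 0:
        raise ValueError("`Active matter:` line not found")

    # Show the pending edit; write nothing unless the user agrees.
    diff = "".join(difflib.unified_diff(
        old.splitlines(keepends=True),
        new.splitlines(keepends=True),
        fromfile="CLAUDE.md",
        tofile="CLAUDE.md",
    ))
    if not confirm(diff):
        return False
    profile.write_text(new, encoding="utf-8")
    return True
```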

## `matter.md` template

```markdown
[WORK-PRODUCT HEADER — per plugin config ## Outputs — differs by role; see `## Who's using this` in the practice-level CLAUDE.md]

# Matter: [Client] — [short description]

**Slug:** [slug]
**Opened:** [YYYY-MM-DD]
**Status:** active
**Confidentiality:** [standard / heightened / clean-team]

---

## Parties

**Client:** [name]
**Counterparty:** [name(s)]

## Matter type

[vendor MSA | customer agreement | NDA | SaaS subscription | amendment | renewal | other — with one-line rationale]

## Key facts

[2–5 sentences. What this matter is about. Who the stakeholders are. What's at stake. What makes it different from the default playbook.]

## Matter-specific overrides

*Any deviation from the practice-level playbook that applies to this matter and only this matter.*

- [e.g., "LoL cap: client requires 24 months, not house standard 12."]
- [e.g., "Tone: relationship-preserving — counterparty is a strategic partner."]
- [e.g., "Governing law: must be English law, not Delaware."]

## Related matters

- [slug — one line why related]

## Notes on confidentiality

[If heightened or clean-team, describe why. Who may see matter files. Whether cross-matter context is permissible even if globally on.]
```

## `history.md` seed

```markdown
# History: [Client] — [short description]

Append-only event log. Most recent at top.

---

## [YYYY-MM-DD] — Matter opened

Intake completed. Slug: `[slug]`. Status: active.
[Any initial context worth preserving beyond matter.md — e.g., "Opened in response to inbound MSA draft from [counterparty]."]
```

## Cross-matter context

The practice-level CLAUDE.md has a `Cross-matter context:` flag. When it's `off` (the default), a skill working in matter A **never reads** files in `matters/B/` for any other `B`. Period. This is the confidentiality guarantee the setting exists to provide.

When it's `on`, a skill still loads only the active matter by default. It may read files across matter folders only when the user explicitly asks it to (e.g., "compare our position on liability caps across the last five vendor matters").
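The rule reduces to a small read guard. A minimal sketch, assuming archived matters count as other matters and files outside `matters/` are practice-level; `may_read` and its parameters are hypothetical, and any per-matter restriction under `## Notes on confidentiality` is not modeled.

```python
from pathlib import Path
from typing import Optional


def may_read(
    matters: Path,
    path: Path,
    active: Optional[str],
    cross_matter_on: bool,
    user_asked: bool,
) -> bool:
    """Hypothetical guard: may a skill in the active matter read this path?"""
    try:
        # resolve() collapses `..` and symlinks before the comparison.
        relative = path.resolve().relative_to(matters.resolve())
    except ValueError:
        # Assumption: anything outside matters/ is practice-level context.
        return True

    if active is not None and relative.parts[:1] == (active,):
        return True  # the active matter's own files

    # Any other matter (archived included) needs the flag and an explicit request.
    return cross_matter_on and user_asked
```

Resolving the path first matters: `matters/A/../B/notes.md` looks like a file in A but belongs to B.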

## What this skill does not do

- **Run a conflicts check.** Conflicts are the practitioner's/firm's job; the intake captures what the user declares.
- **Enforce retention.** Closing archives a matter; it does not delete. Retention policy is out of scope.
- **Auto-route outputs.** The substantive skill decides where to write; this skill tells it *which folder* is active, not what to put in it.
- **Decide whether cross-matter is appropriate.** It reads the flag and obeys.
