---
name: oc-status
description: Generate weekly status-request email drafts to outside counsel across the active portfolio — markdown per matter, plus Gmail drafts when the MCP is available. Use when the user asks for OC status requests, weekly outside counsel check-ins, or wants per-matter status emails drafted from the portfolio log.
argument-hint: "[--all | --slug=foo | --no-gmail]"
---

# /oc-status

To run weekly, set a recurring reminder to invoke `/litigation-legal:oc-status`. Automated scheduling requires a scheduled-tasks integration, which is not bundled.

1. Load `~/.claude/plugins/config/claude-for-legal/litigation-legal/matters/_log.yaml`, filter per default rules (or per flags).
2. Load `~/.claude/plugins/config/claude-for-legal/litigation-legal/CLAUDE.md` → outside counsel directive style, signer defaults, budget posture.
3. Follow the workflow and reference below.
4. For each matter in scope: read `matter.md` + `history.md`, draft per-matter email.
5. Write markdown to `~/.claude/plugins/config/claude-for-legal/litigation-legal/oc-status/[YYYY-MM-DD]/[slug].md`.
6. If the Gmail MCP is authenticated and `--no-gmail` is not set: create Gmail drafts. Else: markdown-only; note why in the summary.
7. Write `~/.claude/plugins/config/claude-for-legal/litigation-legal/oc-status/[YYYY-MM-DD]/_summary.md` — what ran, what was skipped and why.

---

# OC Status

## Purpose

Writing the same status-request email to outside counsel every week across 5–15 matters is mechanical cognitive tax. The content is consistent per matter (status, decisions pending, budget check). The audience is consistent (OC lead partner). The tone is consistent (per house outside-counsel-directive style). A scheduled task drafts all of them; counsel reviews and sends.

## Load context

- `~/.claude/plugins/config/claude-for-legal/litigation-legal/matters/_log.yaml` — the filtering and field source
- `~/.claude/plugins/config/claude-for-legal/litigation-legal/matters/[slug]/matter.md` — matter context (current posture, open questions)
- `~/.claude/plugins/config/claude-for-legal/litigation-legal/matters/[slug]/history.md` — recent events to inform what to ask about
- `~/.claude/plugins/config/claude-for-legal/litigation-legal/CLAUDE.md` → outside counsel directive style, signer name/email, budget posture

## Filtering — which matters?

Default filter:

- `status != closed`
- `outside_counsel.firm != null` AND `outside_counsel.lead != null`
- Either: last update more than 10 days old (time for something to have happened) OR has a `next_deadline` within 21 days

Skip matters that had a status update in the last 10 days and have no `next_deadline` within 21 days (no need to re-ping). For matters where `outside_counsel.email` is null, skip only the Gmail draft (it needs an address); still produce the markdown.
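
A minimal sketch of the default filter, to pin down the boundary cases. It takes each `_log.yaml` entry already parsed into a dict with dates as `datetime.date`. The `classify` helper is hypothetical.

```python
from datetime import date

STALE_DAYS = 10     # last update more than 10 days old
DEADLINE_DAYS = 21  # next_deadline within 21 days


def classify(matter: dict, today: date) -> tuple[bool, bool, str]:
    """Return (write_markdown, gmail_eligible, reason) for one log entry."""
    oc = matter.get("outside_counsel") or {}
    if matter.get("status") == "closed":
        return False, False, "closed"
    if not (oc.get("firm") and oc.get("lead")):
        return False, False, "no outside counsel assigned"

    last = matter["last_updated"]
    stale = (today - last).days > STALE_DAYS

    deadline = matter.get("next_deadline")
    due_soon = deadline is not None and 0 <= (deadline - today).days <= DEADLINE_DAYS

    # Either condition in the default filter is enough.
    if not (stale or due_soon):
        return False, False, "recent update"

    # A null email blocks only the Gmail draft, never the markdown.
    return True, bool(oc.get("email")), "stale" if stale else "upcoming deadline"


# Hypothetical entry: updated 5 days ago, deadline in 11 days, no email on file.
example = {
    "status": "active",
    "outside_counsel": {"firm": "Example LLP", "lead": "A. Partner", "email": None},
    "last_updated": date(2025, 1, 8),
    "next_deadline": date(2025, 1, 24),
}
print(classify(example, date(2025, 1, 13)))  # (True, False, 'upcoming deadline')
```

The returned reason can feed the "Reason for inclusion" and "Skipped" columns of the run summary.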

Flags:

- `--all` → draft for every active matter regardless of recency
- `--slug=[slug]` → draft for one matter only (ad-hoc request)
- `--no-gmail` → skip Gmail draft creation even if MCP is available

## Per-matter email draft

Each email has the same skeleton; content is matter-specific.

**Subject:** per house convention (from `~/.claude/plugins/config/claude-for-legal/litigation-legal/CLAUDE.md` outside counsel directive style; fallback: `[Matter: [matter name]] — Weekly status update`)

**Body skeleton:**

```
[lead partner first name],

[One sentence opener — natural, matches house tone.]

Checking in on [matter name]. A few items:

1. **Status since [date of last update captured in history.md]** — what's moved, what's pending? Any filings, hearings, correspondence, or calls since we last touched base?

2. **Upcoming deadlines** — I show [next_deadline from log + any deadlines in matter.md]. Confirm coverage plan and any dates we should add.

3. **Decisions pending** — [pull open questions from matter.md that require OC input; if none, omit this numbered item and renumber]

4. **Budget** — [monthly / quarterly / on-request per `~/.claude/plugins/config/claude-for-legal/litigation-legal/CLAUDE.md` budget posture]. Where are we against [budget authorization from matter.md]? Any variance to flag?

[If material and relevant: 5. Specific ask — e.g., "Please send me the latest draft of the motion to dismiss before [date]" — drawn from matter.md open questions.]

[Signoff — name, role, contact. From `~/.claude/plugins/config/claude-for-legal/litigation-legal/CLAUDE.md` signer default for OC directives.]
```

Adapt tone per `~/.claude/plugins/config/claude-for-legal/litigation-legal/CLAUDE.md` outside counsel directive style — some shops are "dear counsel" formal; others are first-name-and-bullets. Match.
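
The skeleton's omit-and-renumber rule can be sketched by collecting items first and numbering them last. The function and parameter names are hypothetical, the wording is abbreviated from the skeleton, and the inputs are assumed to be already extracted from `_log.yaml`, `matter.md`, and `history.md`.

```python
from typing import Optional


def numbered_items(last_update: str, deadlines: list[str], decisions: list[str],
                   budget: str, ask: Optional[str] = None) -> str:
    """Build the numbered section of the email body (hypothetical helper)."""
    items = [f"**Status since {last_update}**: what's moved, what's pending?"]

    # Assumption: fallback wording when no deadlines are on file.
    shown = "; ".join(deadlines) or "no dates on my side"
    items.append(f"**Upcoming deadlines**: I show {shown}. "
                 "Confirm coverage plan and any dates we should add.")

    # Omit the item entirely when nothing needs OC input.
    if decisions:
        items.append("**Decisions pending**: " + "; ".join(decisions))

    items.append(f"**Budget**: where are we against {budget}? Any variance to flag?")

    # The specific ask is optional and always comes last.
    if ask:
        items.append(f"**Specific ask**: {ask}")

    # Numbering happens after selection, so omitted items leave no gap.
    return "\n\n".join(f"{n}. {text}" for n, text in enumerate(items, start=1))
```

With no pending decisions, Budget becomes item 3 and a specific ask, if any, becomes item 4.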

## Output

### Markdown drafts

Write to: `~/.claude/plugins/config/claude-for-legal/litigation-legal/oc-status/[YYYY-MM-DD]/[slug].md`

Each file is one email, formatted as:

```markdown
[WORK-PRODUCT HEADER — per plugin config ## Outputs — differs by role; see `## Who's using this`]

# [Matter name] — OC status request — [YYYY-MM-DD]

**To:** [outside_counsel.email from log] ([outside_counsel.lead], [outside_counsel.firm])
**From:** [signer name / email from `~/.claude/plugins/config/claude-for-legal/litigation-legal/CLAUDE.md`]
**Subject:** [subject line]

> The work-product header above applies to this internal record. The outgoing email body below goes to outside counsel on a retained matter, which is itself a privileged communication — apply the house privilege marking (`~/.claude/plugins/config/claude-for-legal/litigation-legal/CLAUDE.md` privilege conventions) at the top of the email sent, typically `Privileged & Confidential — Attorney-Client Communication / Attorney Work Product`, not this internal work-product header.

---

[body per skeleton]
```

### Send gate (closing note on every draft)

Append the following to each markdown draft, immediately below the body and above any run metadata. Strip it before sending:

> This is a draft status email for attorney review before sending to outside counsel. Check for privileged content you did not intend to share outside the engagement circle, factual accuracy, tone, and budget posture. Do not send unreviewed — even routine weekly check-ins can surface theory, strategy, or concessions the sender didn't mean to put in writing.
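
A sketch of keeping the internal record and the outgoing email apart, so the work-product header and the send gate stay out of what outside counsel receives. The helper names are hypothetical; the header, marking, and gate text are assumed to be passed in as strings read from the plugin config and this file.

```python
from datetime import date
from pathlib import Path

ROOT = Path("~/.claude/plugins/config/claude-for-legal/litigation-legal")


def draft_path(day: date, slug: str) -> Path:
    """oc-status/[YYYY-MM-DD]/[slug].md; call .expanduser() before writing."""
    return ROOT / "oc-status" / day.isoformat() / f"{slug}.md"


def internal_record(header: str, preamble: str, body: str, gate: str) -> str:
    """Markdown file contents (hypothetical helper).

    `preamble` holds the title, To/From/Subject lines, and marking note.
    The send gate goes immediately below the body as a blockquote.
    """
    return "\n\n".join([header, preamble, "---", body, f"> {gate}"]) + "\n"


def outgoing_body(privilege_marking: str, body: str) -> str:
    """Email text (hypothetical helper): house marking plus body, nothing internal."""
    return f"{privilege_marking}\n\n{body}\n"
```

Building the outgoing text from its parts, rather than deleting lines from the markdown file, leaves nothing to forget to strip.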

### Gmail drafts (if MCP available)

If the Gmail draft-creation MCP is authenticated:

- Create one draft per matter in the user's Gmail with `to`, `from`, `subject`, `body` populated (skip matters with no `outside_counsel.email`)
- The draft sits in the Drafts folder; the user reviews and sends Monday morning

If the Gmail MCP is NOT available or draft creation fails: fall back to markdown-only and tell the user.
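
A minimal sketch of the fallback behavior: record an outcome per matter, keep going after a failure, and never retry. `create_draft` is a hypothetical stand-in for whatever draft-creation tool the MCP exposes (not its actual API), with `None` assumed to mean the MCP is unavailable or unauthenticated.

```python
from typing import Callable, Optional


def create_gmail_drafts(emails: list[dict],
                        create_draft: Optional[Callable[[dict], object]],
                        no_gmail: bool = False) -> dict[str, str]:
    """Return {slug: outcome} for the run summary. Markdown is written separately."""
    if no_gmail:
        return {e["slug"]: "skipped: --no-gmail" for e in emails}
    if create_draft is None:
        # Assumption: None signals that the Gmail MCP is not available.
        return {e["slug"]: "skipped: Gmail MCP not available" for e in emails}

    outcomes = {}
    for email in emails:
        if not email.get("to"):
            outcomes[email["slug"]] = "skipped: no OC email in log"
            continue
        try:
            # Hypothetical call shape: one dict with the four populated fields.
            create_draft({k: email[k] for k in ("to", "from", "subject", "body")})
            outcomes[email["slug"]] = "created"
        except Exception as exc:  # broad on purpose: the tool's error types are unknown
            outcomes[email["slug"]] = f"failed: {exc}"
    return outcomes
```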

### Run summary

After processing all matters, write `~/.claude/plugins/config/claude-for-legal/litigation-legal/oc-status/[YYYY-MM-DD]/_summary.md`:

```markdown
# OC Status Run — [YYYY-MM-DD]

**Matters processed:** [N]
**Drafts created:** [N]
**Gmail drafts:** [created / skipped — reason]

## Drafted for

| Matter | OC lead | Last updated | Reason for inclusion |
|---|---|---|---|
| [slug] | [lead] | [date] | [stale / upcoming deadline / --all / --slug] |

## Skipped

| Matter | Reason |
|---|---|
| [slug] | recent update (last touched [date]) |
| [slug] | no OC email in log — update with `/matter-update [slug]` |

## Anomalies

- Matters without outside counsel assigned: [list — if any are high/critical risk, flagged]
- Matters with outside counsel but no email in log: [list]
```
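
The Anomalies section needs the matters the filter rejected, so it has to scan the whole log. A sketch over parsed log entries as dicts; the flag wording is the example's own.

```python
FLAGGED_RISK = {"high", "critical"}


def anomaly_lines(matters: list[dict]) -> list[str]:
    """Return the two bullet lines for the Anomalies section (hypothetical helper)."""
    no_counsel, no_email = [], []
    for m in matters:
        if m.get("status") == "closed":
            continue  # closed matters are skipped, as in the default filter
        oc = m.get("outside_counsel") or {}
        if not (oc.get("firm") and oc.get("lead")):
            risk = m.get("risk")
            flag = f" (FLAG: {risk} risk)" if risk in FLAGGED_RISK else ""
            no_counsel.append(m["id"] + flag)
        elif not oc.get("email"):
            no_email.append(m["id"])
    return [
        "- Matters without outside counsel assigned: " + (", ".join(no_counsel) or "none"),
        "- Matters with outside counsel but no email in log: " + (", ".join(no_email) or "none"),
    ]
```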

## Scheduling

This skill is designed to run weekly. Automated scheduling requires a scheduled-tasks integration that is not bundled with the plugin. To run weekly, set a recurring reminder to invoke `/litigation-legal:oc-status` — e.g., Monday morning on your calendar.

Ad-hoc: `/oc-status` any time. `/oc-status --slug=foo` for a single matter.

## What this skill does not do

- **Send the emails.** Drafts only. Counsel reviews and sends.
- **Generate content it doesn't have.** If `matter.md` is thin, the email is short and asks broad-status questions. The skill doesn't invent specific questions from nothing.
- **Retry failures.** If Gmail draft creation fails mid-run, the skill logs the failure and continues with markdown. The user can retry after fixing auth.
- **Rewrite history.md.** The skill reads it for context and never modifies it. (If OC's response surfaces new events, use `/matter-update [slug]` to log them.)
- **Enforce a minimum template.** If the house tone is "one line, first name, done," the draft honors that and skips the bulleted structure. Match `~/.claude/plugins/config/claude-for-legal/litigation-legal/CLAUDE.md`.
