---
name: portfolio-status
description: Roll up the portfolio from _log.yaml — risk distribution, upcoming deadlines, stale matters, materiality totals, stage distribution, and flagged anomalies. Use when the user asks "where do we stand", "how many open matters", or wants a portfolio rollup or status across all active matters.
argument-hint: "[--all | --risk=high | --stale]"
---

# /portfolio-status

1. Load `~/.claude/plugins/config/claude-for-legal/litigation-legal/CLAUDE.md` → risk calibration (defines how to read the `risk:` field).
2. Follow the workflow and reference below.
3. Parse `~/.claude/plugins/config/claude-for-legal/litigation-legal/matters/_log.yaml`. Exclude closed matters by default (include them with `--all`).
4. Produce rollup: risk distribution, deadlines in next 14/30/60 days, matters with no update in >30 days, materiality totals, stage distribution.
5. Flag anomalies — everything marked critical, overdue next_deadline, matters without outside counsel assigned where risk is medium or high.

---

# Portfolio Status

## Purpose

One read that answers: what do I own right now, what needs attention, and what's slipping? Output is scannable, designed for a lawyer who has three minutes before their next call.

## Load context

- `~/.claude/plugins/config/claude-for-legal/litigation-legal/matters/_log.yaml` — source of truth
- `~/.claude/plugins/config/claude-for-legal/litigation-legal/CLAUDE.md` — risk calibration (to interpret risk/materiality fields correctly)

## Flags & filters

Default: active matters only (exclude `status: closed`).

Flags:
- `--all`: include closed matters
- `--risk=high` (or `critical` / `medium` / `low`): filter by risk band
- `--stale`: only matters whose `last_updated` is more than 30 days old
- `--type=employment`: filter by matter type
- `--owner=[name]`: filter by business/HR/comms owner
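
A minimal sketch of how the default and the flags could narrow the log, assuming `_log.yaml` has already been parsed into a list of dicts with real `date` values. The function name is hypothetical and the sample matters are made up. The `id`, `type`, and `internal_owners` keys follow the log row shown in the matter-intake skill.

```python
from datetime import date, timedelta


def filter_matters(matters, today, include_closed=False, risk=None,
                   stale=False, matter_type=None, owner=None):
    """Hypothetical helper."""
    cutoff = today - timedelta(days=30)
    selected = []
    for m in matters:
        closed = m.get("status") == "closed"
        if closed and not include_closed:  # default view; --all lifts it
            continue
        if risk is not None and m.get("risk") != risk:  # --risk
            continue
        if stale:  # --stale: open and last touched before the cutoff
            updated = m.get("last_updated")
            if closed or updated is None or updated >= cutoff:
                continue
        # Matter type is stored under the `type` key.
        if matter_type is not None and m.get("type") != matter_type:
            continue
        # `internal_owners` maps a role (business_lead/hr_partner/comms_contact) to a name.
        if owner is not None and owner not in (m.get("internal_owners") or {}).values():
            continue
        selected.append(m)
    return selected


# Made-up sample data.
sample = [
    {"id": "matter-a", "status": "active", "risk": "high", "type": "employment",
     "last_updated": date(2025, 1, 2), "internal_owners": {"hr_partner": "Owner A"}},
    {"id": "matter-b", "status": "closed", "risk": "low", "type": "contract",
     "last_updated": date(2024, 6, 1), "internal_owners": {"business_lead": "Owner B"}},
]
print([m["id"] for m in filter_matters(sample, date(2025, 3, 1), stale=True)])
# prints ['matter-a']
```

Closed matters never count as stale here, even with `--all`, which matches the stale check in `## Anomaly rules`.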

## The rollup

```markdown
[WORK-PRODUCT HEADER — per plugin config ## Outputs — differs by role; see `## Who's using this`]

# Portfolio Status — [today]

**Active matters:** [N]
**Closed (ytd):** [N] *(shown only with --all)*

---

## By risk

| Risk | Count | Matters |
|---|---|---|
| Critical | [N] | [slugs] |
| High | [N] | [slugs] |
| Medium | [N] | [count only — expand with `--risk=medium`] |
| Low | [N] | [count only] |

## Upcoming deadlines

| Within | Matters |
|---|---|
| 14 days | [slug — deadline — brief] |
| 15–30 days | [...] |
| 31–60 days | [...] |

*Overdue `next_deadline` flagged separately below.*

## Materiality

| Category | Count | Total exposure (midpoint) |
|---|---|---|
| Reserved | [N] | [$X] |
| Disclosed | [N] | [$X] |
| Monitored | [N] | — |
| None | [N] | — |

## By stage

[table: pleadings / discovery / dispositive motions / trial prep / settlement / appeal]

---

## ⚠️ Anomalies & flags

- **Overdue deadlines:** [list slugs where next_deadline has passed]
- **Stale (>30d no update):** [list]
- **Conflicts unresolved:** [list slugs with `conflicts.status in [pending, not-run]`]
- **Conflicts bypassed (override active):** [list slugs where `conflicts.override.by` is populated — permanent flag until manually cleared]
- **High/critical risk without outside counsel:** [list]
- **Reserved without last_updated in >60d:** [list] — reserve recalibration likely overdue
- **Hold not issued on active litigation:** [list]
- **Missing fields:** [slug → field]

---

## Closing advice

[One or two sentences on what to look at first. Not boilerplate: include only if something truly stands out.]
```
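
The deadline and materiality tables involve a little arithmetic, so here is one possible way to fill them. Both function names are hypothetical and the sample figures are made up. Exposure is read from the log's `exposure_range` string, and each window's upper bound is inclusive, as in the table rows.

```python
import re
from datetime import date

PRICED = ("reserved", "disclosed")  # the two rows that show a dollar total
CATEGORIES = PRICED + ("monitored", "none")


def deadline_bucket(next_deadline, today):
    """Hypothetical helper: pick the table row. Bounds are inclusive."""
    if next_deadline is None:
        return None
    days = (next_deadline - today).days
    if days < 0:
        return "overdue"  # reported under anomalies, not in the table
    if days <= 14:
        return "14 days"
    if days <= 30:
        return "15-30 days"
    if days <= 60:
        return "31-60 days"
    return None  # beyond the 60-day horizon


def materiality_rows(matters):
    """Hypothetical helper: count per category, sum rough midpoints for priced rows."""
    rows = {c: {"count": 0, "midpoint": 0.0 if c in PRICED else None}
            for c in CATEGORIES}
    for m in matters:
        row = rows.get(m.get("materiality"))
        if row is None:  # null or unrecognized value: not counted in any row
            continue
        row["count"] += 1
        # The range is stored as a string in exposure_range, such as "$2M–$5M".
        bounds = re.findall(r"\$([\d.]+)M", m.get("exposure_range") or "")
        if row["midpoint"] is not None and len(bounds) == 2:
            low, high = (float(b) * 1_000_000 for b in bounds)
            row["midpoint"] += (low + high) / 2
    return rows


# Made-up sample data.
print(deadline_bucket(date(2025, 3, 15), date(2025, 3, 1)))  # prints 14 days
rows = materiality_rows([
    {"materiality": "reserved", "exposure_range": "$1M–$3M"},
    {"materiality": "monitored"},
])
print(rows["reserved"])  # prints {'count': 1, 'midpoint': 2000000.0}
```

A deadline due today lands in the 14-day row, since overdue means `next_deadline < today`. A reserved matter with no exposure range, or one this pattern can't read, still counts but adds nothing to the total, so the total can understate exposure.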

## Anomaly rules

These are the checks that make the skill useful rather than decorative:

1. **Overdue deadline:** `next_deadline < today` and `status != closed`
2. **Stale:** `last_updated < today - 30d` and `status != closed`
3. **Conflicts unresolved:** `conflicts.status in [pending, not-run]` and `status != closed`
   - **3b. Conflicts override active:** `conflicts.override.by != null` (never auto-clears)
4. **High-risk uncovered:** `risk in [high, critical]` and `outside_counsel.firm == null`
5. **Stale reserve:** `materiality == reserved` and `last_updated < today - 60d`
6. **Hold gap:** `status in [threatened, active, discovery, trial, appeal]` and `legal_hold.issued == false` — preservation duty attaches at reasonable anticipation, so `threatened` matters are in scope.
7. **Missing fields:** any required field null — `risk`, `materiality`, `status`, `opened`, `conflicts.status`
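
The rules above can be sketched as one pass over a single matter. Field paths come from the rules; the helper names, flag labels, and sample matter are hypothetical. It assumes dates are already parsed to `date` objects and that an absent key reads the same as null.

```python
from datetime import date, timedelta

REQUIRED = ["risk", "materiality", "status", "opened", "conflicts.status"]
HOLD_STATUSES = {"threatened", "active", "discovery", "trial", "appeal"}


def field(matter, path):
    """Hypothetical helper: read a dotted path. Assumption: absent means null."""
    node = matter
    for key in path.split("."):
        if not isinstance(node, dict):
            return None
        node = node.get(key)
    return node


def flag_anomalies(matter, today):
    """Hypothetical helper: return a label for each rule the matter trips."""
    flags = []
    is_open = field(matter, "status") != "closed"
    deadline = field(matter, "next_deadline")
    updated = field(matter, "last_updated")

    if is_open and deadline is not None and deadline < today:  # overdue
        flags.append("overdue")
    if is_open and updated is not None and updated < today - timedelta(days=30):
        flags.append("stale")
    if is_open and field(matter, "conflicts.status") in ("pending", "not-run"):
        flags.append("conflicts-unresolved")
    if field(matter, "conflicts.override.by") is not None:  # fires even if closed
        flags.append("conflicts-override")
    if (field(matter, "risk") in ("high", "critical")
            and field(matter, "outside_counsel.firm") is None):
        flags.append("high-risk-uncovered")
    if (field(matter, "materiality") == "reserved" and updated is not None
            and updated < today - timedelta(days=60)):
        flags.append("stale-reserve")
    # Literal reading of the rule: only an explicit false counts as a gap.
    if (field(matter, "status") in HOLD_STATUSES
            and field(matter, "legal_hold.issued") is False):
        flags.append("hold-gap")
    flags.extend(f"missing:{p}" for p in REQUIRED if field(matter, p) is None)
    return flags


# Made-up sample matter.
matter = {
    "status": "threatened", "risk": "high", "materiality": "reserved",
    "opened": date(2024, 10, 1), "last_updated": date(2024, 12, 1),
    "next_deadline": date(2025, 2, 20), "conflicts": {"status": "pending"},
    "outside_counsel": {"firm": None}, "legal_hold": {"issued": False},
}
print(flag_anomalies(matter, date(2025, 3, 1)))
```

Read literally, a matter with no `legal_hold` block trips neither the hold-gap check nor the missing-fields check, so that case is worth a manual look.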

## Close with the next-steps decision tree

End with the next-steps decision tree per CLAUDE.md `## Outputs`. Customize the options to what this skill just produced — the five default branches (draft the X, escalate, get more facts, watch and wait, something else) are a starting point, not a lock-in. The tree is the output; the lawyer picks.

If the portfolio has more than ~10 matters, or any time the user asks: offer the dashboard (see CLAUDE.md `## Outputs → Dashboard offer for data-heavy outputs`). Shape the offer for this output — counts by risk tier, a timeline of upcoming deadlines, and a sortable matter ledger with status, conflicts check, and last-touched date.

## What this skill does not do

- Make decisions. It surfaces what needs attention; the user decides priority.
- Claim precision it doesn't have. Exposure midpoints are rough and should be labeled as such.
- Replace a real matter management system (MMS). This is a working-memory rollup, not a system of record.
