---
name: privilege-log-review
description: First-pass privilege log review — make the obvious privilege calls and flag the hard ones for attorney review without making close calls. Use when the user says "review the privilege log", "priv log", "check privilege on these docs", or has a log to QA before production.
argument-hint: "[log file, or document set]"
---

# /privilege-log-review

1. Load `~/.claude/plugins/config/claude-for-legal/litigation-legal/CLAUDE.md` → review protocol, priv log format.
2. Follow the workflow and reference below.
3. For each entry: obvious priv / obvious not priv / needs attorney review. Flag reasons.
4. Output: reviewed log with flags. Attorney reviews all flags before production.

---

# Privilege Log Review

## Disclosed-document use restrictions

Before working with a set of litigation documents, ask: "Were any of these documents obtained through disclosure or discovery in legal proceedings?" If yes:

- **England & Wales (CPR 31.22):** Documents obtained through disclosure are subject to the implied undertaking — you may only use them for the purpose of the proceedings in which they were disclosed, unless the court grants permission, the disclosing party consents, or the document has been read in open court. Using them for a different matter, a different claim, or a commercial purpose without permission is a contempt.
- **US:** Protective orders and Rule 26(c) may impose similar restrictions. Check the order.
- **Other jurisdictions:** Similar restrictions commonly apply. Check the local rule.

Confirm: "This use is within the proceedings in which the documents were disclosed, or I have permission / consent, or the documents are now public." If not confirmed, flag it: "⚠️ Disclosed documents may have use restrictions. Confirm this use is permitted before proceeding."
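
The confirmation step can be sketched as a small check that defaults to flagging. This is a minimal illustration, not part of the plugin: the function and parameter names are hypothetical, and it assumes the user's answers have already been reduced to yes/no values. Whether a use is actually permitted remains a legal question.

```python
from typing import Optional

WARNING = (
    "⚠️ Disclosed documents may have use restrictions. "
    "Confirm this use is permitted before proceeding."
)


# Hypothetical helper: names and boolean inputs are assumptions for illustration.
def use_restriction_flag(
    from_disclosure: bool,
    same_proceedings: bool = False,
    permission_or_consent: bool = False,
    now_public: bool = False,
) -> Optional[str]:
    """Return the warning text, or None when no flag is needed."""
    if not from_disclosure:
        return None  # the restriction only concerns disclosed/discovered documents
    if same_proceedings or permission_or_consent or now_public:
        return None  # at least one permitted basis was confirmed
    return WARNING  # nothing confirmed, so flag
```

Every basis defaults to `False`, so an unanswered question produces the warning rather than silence.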

## Matter context

Check `## Matter workspaces` in the practice-level CLAUDE.md. For litigation-legal the default is `Enabled: ✓`, so every case gets its own matter workspace. If `Enabled` is `✗` (you turned it off because you work one case at a time), skip the rest of this paragraph and use practice-level context. If workspaces are enabled and there is no active matter, ask: "Which matter is this for? Run `/litigation-legal:matter-workspace switch <slug>` or say `practice-level`." Load the active matter's `matter.md` for matter-specific context and overrides. Write outputs to the matter folder at `~/.claude/plugins/config/claude-for-legal/litigation-legal/matters/<matter-slug>/`. Never read another matter's files unless `Cross-matter context` is `on`.
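
The branching above, as a rough sketch. Only the folder path comes from this skill; the function names, the returned mode labels, and the assumption that `Enabled` and `Cross-matter context` have already been read into booleans are all hypothetical.

```python
from pathlib import Path
from typing import Optional, Tuple

# "~" is left unexpanded here; call .expanduser() before any real file I/O.
MATTERS = Path("~/.claude/plugins/config/claude-for-legal/litigation-legal/matters")


# Hypothetical helper: the mode labels are assumptions for illustration.
def resolve_context(enabled: bool, active_slug: Optional[str]) -> Tuple[str, Optional[Path]]:
    """Return (mode, matter folder) for the current session."""
    if not enabled:
        return "practice-level", None  # workspaces are turned off
    if not active_slug:
        return "ask", None  # stop and ask which matter this is for
    return "matter", MATTERS / active_slug  # holds matter.md and receives outputs


# Hypothetical helper: guards reads across matter folders.
def may_read(active_slug: str, target_slug: str, cross_matter_on: bool) -> bool:
    """Allow the active matter always, other matters only when the setting is on."""
    return target_slug == active_slug or cross_matter_on
```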

---

## Purpose

A privilege log has three kinds of entries: obviously privileged, obviously not, and the ones that need thought. This skill sorts the first two kinds so the attorney's time goes entirely to the third.

**This is a first pass. The attorney reviews every flag. No exceptions.**

## Record fidelity — pinpoints and citation coverage

When this skill cites a rule, local variant, or authority for a privilege call (FRCP 26(b)(5)(A), state rule, local rule, case on waiver scope, case on dominant purpose), two rules apply.

**Pinpoint cites must support the whole proposition.** If the review cites one rule or case to support a multi-part proposition — "the log must describe each document and withhold only materials prepared in anticipation of litigation" — verify the pinpoint covers every element. If it only covers one, split the cite or narrow the proposition. A cite that backs part of a privilege position gets the position rejected when opposing counsel reads the cite and points out it doesn't reach the contested element. This is the "misgrounded citation" failure mode: the cite exists, the passage exists, but it doesn't support the proposition as stated.

**Extract all citations before checking any.** When this review cites authority — or when a separate citation-check is requested on the log, a related brief, or the supporting motion:

1. **First pass: extract.** Read the document and build a list of every citation (rules, cases, statutes, local orders, record cites). Report the count: "Found [N] citations."
2. **Second pass: check.** Check each against the source. Don't sample. Don't stop at the first five.
3. **Report coverage.** "Checked [N] of [M] citations. [K] could not be retrieved — verify manually. [J] confirmed. [I] flagged as potential miscitations. [H] flagged as misgrounded (cite exists but doesn't support the proposition)."
4. **When source text is unavailable, say "could not check," never "confirmed."** A false positive is worse than a "couldn't check" — it lets a bad cite through.
5. **The hardest errors to catch are partial-support cites.** Read the proposition, read the source, and compare them element by element.
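
The bookkeeping behind these steps can be sketched as follows. It assumes each extracted citation ends in exactly one bucket (M = K + J + I + H) and that "checked" means M minus the K that could not be retrieved. The status labels and function names are hypothetical, and the element-by-element comparison itself still has to be done by reading the source.

```python
from collections import Counter
from typing import Dict, List

# Hypothetical status labels, one per bucket in the coverage report.
STATUSES = {"unretrieved", "confirmed", "miscited", "misgrounded"}


def status_for(retrieved: bool, cite_accurate: bool, elements_supported: List[bool]) -> str:
    """Assign one citation to a bucket."""
    if not retrieved:
        return "unretrieved"  # never "confirmed" without the source text
    if not cite_accurate:
        return "miscited"
    if elements_supported and all(elements_supported):
        return "confirmed"  # every element of the proposition is covered
    return "misgrounded"  # the cite exists, but support is partial or absent


def coverage_report(results: Dict[str, str]) -> str:
    """Render the coverage line from a {citation: status} mapping."""
    unknown = set(results.values()) - STATUSES
    if unknown:
        raise ValueError(f"citations without a valid status: {sorted(unknown)}")
    n = Counter(results.values())
    total = len(results)
    checked = total - n["unretrieved"]  # assumption: N = M - K
    return (
        f"Checked {checked} of {total} citations. "
        f"{n['unretrieved']} could not be retrieved \u2014 verify manually. "
        f"{n['confirmed']} confirmed. "
        f"{n['miscited']} flagged as potential miscitations. "
        f"{n['misgrounded']} flagged as misgrounded "
        "(cite exists but doesn't support the proposition)."
    )
```

Rejecting any citation that lacks a valid status keeps a sampled check from being reported as a full one.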

## Load context

`~/.claude/plugins/config/claude-for-legal/litigation-legal/CLAUDE.md` → privilege log format, review protocol.

**Conflicts gate — unbypassable.** Before reviewing a privilege log, check `~/.claude/plugins/config/claude-for-legal/litigation-legal/matters/_log.yaml` for the matter slug. If the matter is not in `_log.yaml`, refuse and route:

> "I don't see [matter slug] in the matter log. Run `/litigation-legal:matter-intake` first so the conflicts check runs and the matter workspace is set up. I won't review a privilege log on a matter that hasn't been intaken — the conflicts check is the gate, and a privilege log review is work product that needs to live in the matter file."

**Jurisdiction matters.** Privilege scope (attorney-client, or A/C, and work product), waiver doctrine, and log-form requirements vary materially across federal circuits and state courts. This review applies the rules for the forum specified in config. If the matter involves a different forum, a transferred case, a multi-jurisdictional production, or a choice-of-law question on privilege, the calls here may not carry over; re-run the review against the controlling forum.
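
The conflicts gate above could look like the sketch below. The schema of `_log.yaml` is not described here, so the sketch assumes the slugs have already been parsed out of it into a collection; `ConflictsGateError` and `require_intake` are hypothetical names.

```python
from typing import Iterable


# Hypothetical exception: signals that review must not start.
class ConflictsGateError(Exception):
    pass


def require_intake(slug: str, logged_slugs: Iterable[str]) -> None:
    """Raise unless the slug is an exact entry in the matter log."""
    # Assumption: logged_slugs was parsed from _log.yaml elsewhere.
    if slug not in set(logged_slugs):
        raise ConflictsGateError(
            f"I don't see {slug} in the matter log. "
            "Run `/litigation-legal:matter-intake` first."
        )
```

Exact matching matters: a substring search over the raw file would let a slug like `acme` pass on the strength of an unrelated `acme-v-beta` entry. There is deliberately no override parameter.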

## Step 0: Research the forum's privilege-log rules

**Before reviewing entries, research the forum's privilege-log requirements (FRCP 26(b)(5)(A) or state equivalent), any local rule variant, and the judge's standing orders. Identify the required fields, the level of description, and any category-log or metadata-log accommodations. Cite primary sources.**

**No silent supplement.** If a research query to the configured legal research tool (Westlaw, CourtListener, Trellis, Descrybe, or firm platform) returns few or no results for the forum's rule, waiver doctrine, or local variant, report what was found and stop. Do NOT fill the gap from web search or model knowledge without asking. Say: "The search returned [N] results from [tool]. Coverage appears thin for [rule / doctrine]. Options: (1) broaden the search query, (2) try a different research tool, (3) search the web — results will be tagged `[web search — verify]` and should be checked against a primary source before relying, or (4) leave the `[UNCERTAIN]` marker and stop here. Which would you like?" A lawyer decides whether to accept lower-confidence sources; the skill does not decide for them.

**Source attribution.** Tag every rule reference and authority in the review output with where it came from: `[Westlaw]`, `[CourtListener]`, `[Trellis]`, `[Descrybe]`, or the MCP tool name for citations retrieved from a legal research connector; `[web search — verify]` for web-search citations; `[model knowledge — verify]` for citations recalled from training data; `[user provided]` for citations the reviewing attorney supplied. Citations tagged `verify` carry higher fabrication risk and should be checked first. Never strip or collapse the tags — they are the reviewing attorney's signal about which authorities to re-confirm before service.
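
One way to apply the tags and surface the riskier citations first is sketched below. The tag text comes from this section; the short origin keys (`web`, `model`, `user`) and both function names are assumptions for illustration.

```python
from typing import List, Tuple

DASH = "\u2014"  # the dash character used inside the "verify" tags

# Hypothetical origin keys mapped to the fixed tags.
FIXED_TAGS = {
    "web": f"[web search {DASH} verify]",
    "model": f"[model knowledge {DASH} verify]",
    "user": "[user provided]",
}


def source_tag(origin: str) -> str:
    """Return a fixed tag, or wrap a research connector / MCP tool name in brackets."""
    return FIXED_TAGS.get(origin, f"[{origin}]")


def recheck_order(cites: List[Tuple[str, str]]) -> List[str]:
    """Render (citation, origin) pairs with tags, listing "verify" citations first."""
    tagged = [f"{cite} {source_tag(origin)}" for cite, origin in cites]
    # False sorts before True, and the stable sort keeps the original order otherwise.
    return sorted(tagged, key=lambda line: not line.endswith(f"{DASH} verify]"))
```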

**Waiver doctrine differs by privilege type:**

- **Attorney-client privilege waiver** is often broad: subject-matter waiver can sweep in related communications on the same topic.
- **Work-product waiver** is narrower: courts typically distinguish opinion work product (stronger protection) from fact work product. Waiver of fact work product doesn't automatically waive opinion work product.

Confirm the forum's waiver doctrine for each privilege claimed before recommending production of anything. `[UNCERTAIN]` flags stay on waiver calls until counsel confirms.

## The calls

**Three-state rule. The skill never silently decides a subjective threshold isn't met.** On any uncertain call — dominant purpose unclear, litigation contemplation borderline, mixed legal/business content, ambiguous third-party presence — the skill keeps the privilege designation on and adds a ⚠️ flag for the attorney. Under-marking waives privilege (one-way door); over-marking is corrected by the attorney in review (two-way door). Prefer the recoverable error.

**In-house counsel privilege is jurisdiction-specific and contested.** Before classifying any communication with in-house counsel as privileged, check the jurisdiction:

- **US:** In-house counsel communications are generally privileged when made for the purpose of obtaining or providing legal advice, and the attorney is acting in a legal (not business) capacity. The legal-vs-business distinction is fact-specific and contested.
- **EU (competition / DG COMP proceedings):** Under *Akzo Nobel Chemicals v. Commission* (C-550/07 P), communications with in-house counsel are NOT privileged in EU competition proceedings. The CJEU held privilege applies only to communications with independent external lawyers. If the matter involves EU competition or state aid, in-house counsel documents are compellable.
- **Germany (Syndikusanwalt):** The German Syndikusanwalt has a hybrid status. Privilege depends on the capacity in which the lawyer was acting and whether the communication is in the "advocate" or "employee" role. Post-2016 registration rules changed the analysis.
- **UK:** In-house counsel privilege is generally recognized, but the "dominant purpose" test applies, and courts scrutinize the legal-vs-commercial advice distinction.
- **France, Belgium, some other EU:** In-house lawyers may not be members of the bar, and their communications may have no privilege at all.

**Never classify an in-house counsel communication as "confidently privileged" without stating which privilege regime applies.** If the matter involves non-US jurisdictions, especially EU competition or any EU regulator: "Documents from in-house counsel may have NO privilege in [jurisdiction]. Under *Akzo Nobel*, in-house communications are compellable in EU competition proceedings. Flag for review by a [jurisdiction] litigation specialist before asserting privilege."

The ✅ "confidently privileged, no flag" tier below is the one designed to bypass attorney review. That's exactly where the *Akzo Nobel* risk lives. When the jurisdiction is non-US or the matter touches EU regulators, there is no ✅ tier for in-house communications — everything goes to 🟡 "flag for attorney review with jurisdiction note."
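
A minimal sketch of that routing for in-house communications. The function name, the `"confident"` / `"flag"` labels, and the plain `"US"` jurisdiction code are assumptions; `clearly_legal` should be true only when the legal-vs-business question is not close.

```python
from typing import Optional, Tuple


# Hypothetical helper: labels and inputs are assumptions for illustration.
def inhouse_tier(
    jurisdiction: Optional[str],
    touches_eu_regulator: bool,
    clearly_legal: bool,
    third_party_copied: bool,
) -> Tuple[str, str]:
    """Return (tier, note) for a communication with in-house counsel."""
    if not jurisdiction:
        return "flag", "privilege regime not identified"
    if touches_eu_regulator:
        return "flag", "EU regulator involved: Akzo Nobel risk, specialist review"
    if jurisdiction != "US":
        return "flag", f"in-house privilege may not exist in {jurisdiction}"
    if clearly_legal and not third_party_copied:
        return "confident", "regime: US"  # the regime is always stated
    return "flag", "legal-vs-business or third-party question"
```

The jurisdiction checks run before the content checks, so clearly legal advice cannot reach the unflagged tier outside a US-only matter.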

### Confidently privileged (✅) — keep designation, no flag

- Communication between client and outside counsel seeking/providing legal advice, no third parties copied
- Communication between client and in-house counsel, clearly legal (not business) advice, no third parties
- Work product created in anticipation of litigation, by or for counsel
- Communications within the control group about legal strategy

### Uncertain — keep designation AND flag (✅ + ⚠️)

The default for anything that isn't confidently ✅ or ❌. The skill does not drop a privilege designation based on its own assessment of a subjective test. Examples:

- **In-house counsel doing both legal and business** — was this communication legal advice or business advice? The dominant-purpose call is the attorney's, not the skill's.
- **Third party present** — is the third party within the privilege (common interest, agent) or does their presence waive? Keep the designation; flag for attorney.
- **Mixed purpose documents** — part legal, part business. Partial redaction? Full withhold? Produce? Keep the designation; flag for attorney to decide the treatment.
- **Attachments** — analyze separately and keep each attachment's designation unless confidently ❌; flag the ones where privilege turns on a subjective call.
- **Pre-litigation work product** — "reasonable contemplation of litigation" is fact-specific; keep the designation; flag.
- **Waiver risk** — later-share history is ambiguous; keep the designation; flag the waiver question.

Each flag records the specific open question and the evidence cutting each way, so the attorney can decide without re-reading the document cold.

### Confidently not privileged (❌): recommend removal, but note the assessment

Only for the unambiguous cases. The output still records the rationale so the attorney can spot-check it; the skill does not remove the designation from the log on its own.

- No attorney involved anywhere
- Business advice with a lawyer CC'd (CC'ing legal doesn't make it privileged)
- Underlying facts (facts aren't privileged — communications *about* facts can be)
- Third party copied who's clearly outside privilege (breaks confidentiality)
- Attachments that are independently non-privileged (the email might be privileged; the attached spreadsheet of sales numbers is not)

If any of these is *close* — the third party might be an agent, the lawyer's CC might actually be on a legal request — it's uncertain, not ❌. Route it to the uncertain bucket and flag.
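
The three tiers reduce to a short decision rule, sketched below. It assumes the reviewer has already listed, per entry, the clear grounds on each side and any open subjective questions; `Call` and `triage` are hypothetical names, and the code decides nothing subjective itself.

```python
from enum import Enum
from typing import List


# Hypothetical enum for the three states.
class Call(Enum):
    PRIV = "✅ Priv"
    FLAG = "✅ Priv + ⚠️ Flag"
    NOT_PRIV = "❌ Not priv (assessed)"


def triage(priv_grounds: List[str], not_priv_grounds: List[str], open_questions: List[str]) -> Call:
    """Sort one entry; anything short of unambiguous keeps the designation and flags."""
    if open_questions:
        return Call.FLAG  # any close call goes to the attorney
    if priv_grounds and not not_priv_grounds:
        return Call.PRIV
    if not_priv_grounds and not priv_grounds:
        return Call.NOT_PRIV  # a recommendation only
    return Call.FLAG  # conflicting grounds, or no grounds at all
```

`FLAG` is both the first branch and the fall-through, which is how the rule prefers the recoverable error.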

## Workflow

### Step 1: Format check

Does the log have what it needs?

| Field | Present? |
|---|---|
| Date | |
| Author | |
| Recipients (all — TO, CC, BCC) | |
| Document type | |
| Privilege claimed (A/C, WP, both) | |
| Description (enough to assess without revealing privileged content) | |

Missing fields → flag for completion before substantive review.
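
The presence check is mechanical and can be sketched as below, assuming each log row has been loaded as a dictionary. The key names are hypothetical stand-ins for the table's fields, and the required set should follow whatever Step 0 found for the forum. Whether a description is adequate is a separate judgment that this check does not make.

```python
from typing import Any, Dict, List

# Hypothetical keys mirroring the table; adjust to the forum's rule.
REQUIRED = ("date", "author", "recipients", "doc_type", "privilege", "description")


def missing_fields(entry: Dict[str, Any]) -> List[str]:
    """List required fields that are absent, empty, or whitespace-only."""
    return [f for f in REQUIRED if not str(entry.get(f) or "").strip()]


def format_check(log: List[Dict[str, Any]]) -> Dict[int, List[str]]:
    """Map 1-based row numbers to their gaps, omitting complete rows."""
    gaps = {i: missing_fields(e) for i, e in enumerate(log, start=1)}
    return {i: fields for i, fields in gaps.items() if fields}
```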

### Step 2: Entry-by-entry

For each entry:

```
Entry [N] ([Bates]): [✅ Priv | ✅ Priv + ⚠️ Flag | ❌ Not priv (assessed)]
[If ✅ (no flag): one-line reason]
[If ✅ + ⚠️: keep designation; the specific question the attorney needs to answer; evidence cutting each way]
[If ❌: one-line reason — but the designation stays on the log until the attorney removes it]
```

**Never produce an entry that silently strips a privilege designation based on the skill's own subjective call.** A ❌ is a recommendation logged alongside the flag; the attorney acts on it.
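
A sketch of a renderer for the entry format. `Entry`, `render`, and the call keys are hypothetical. The entry is immutable so rendering cannot alter its designation, and a flag is refused unless it carries evidence on both sides.

```python
from dataclasses import dataclass

# Hypothetical call keys mapped to the labels in the entry format.
LABELS = {
    "priv": "✅ Priv",
    "flag": "✅ Priv + ⚠️ Flag",
    "not_priv": "❌ Not priv (assessed)",
}


@dataclass(frozen=True)  # frozen: assigning to a field raises an error
class Entry:
    number: int
    bates: str
    designated: bool = True


def render(entry: Entry, call: str, note: str, ev_for: str = "", ev_against: str = "") -> str:
    """Return the two-line entry; note is the reason, or the open question for a flag."""
    header = f"Entry {entry.number} ({entry.bates}): {LABELS[call]}"
    if call == "flag":
        if not (ev_for and ev_against):
            raise ValueError("a flag needs evidence cutting each way")
        detail = f"keep designation; {note}; for: {ev_for}; against: {ev_against}"
    elif call == "not_priv":
        detail = f"{note}; designation stays on the log until the attorney removes it"
    else:
        detail = note
    return f"{header}\n{detail}"
```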

### Step 3: Pattern flags

Across the log:

- Same issue repeating? (E.g., same third party on 50 entries — one decision resolves 50 flags)
- Over-designation pattern? (If everything's designated without differentiation, surface it for the attorney — but the call to narrow the log is the attorney's, not the skill's. Under-designation waives; over-designation is correctable.)
- Under-description? (Descriptions so vague a court would order in camera review)
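
These patterns can be surfaced with simple counts, as in the sketch below. The entry keys, function names, and thresholds are all assumptions, and word count is only a crude proxy for vagueness. The results are prompts for the attorney, not conclusions.

```python
from collections import Counter, defaultdict
from typing import Any, Dict, List

Log = List[Dict[str, Any]]  # assumed keys: n, third_parties, privilege, description


def repeated_third_parties(log: Log, min_count: int = 2) -> Dict[str, List[int]]:
    """Group entry numbers by third party so one decision can resolve many flags."""
    seen = defaultdict(list)
    for entry in log:
        for party in entry.get("third_parties", []):
            seen[party].append(entry["n"])
    return {party: ns for party, ns in seen.items() if len(ns) >= min_count}


def boilerplate_share(log: Log) -> float:
    """Fraction of entries sharing the most common (privilege, description) pair."""
    if not log:
        return 0.0
    pairs = Counter((e["privilege"], e["description"]) for e in log)
    return pairs.most_common(1)[0][1] / len(log)


def short_descriptions(log: Log, min_words: int = 6) -> List[int]:
    """Entry numbers whose description is under a hypothetical word threshold."""
    return [e["n"] for e in log if len(e["description"].split()) < min_words]
```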

## Output

**Before the privilege log is served on the opposing party,** read `## Who's using this` in `~/.claude/plugins/config/claude-for-legal/litigation-legal/CLAUDE.md`. The consequential act includes serving the log AND designating documents as withheld or produced under a protective-order designation such as Confidential / Highly Confidential / AEO. If the Role is Non-lawyer:

> Submitting a privilege log and designating documents in discovery both have legal consequences — over-designation risks sanctions and loss of credibility; under-designation risks waiver; a misdesignated production may be unrecallable. Have you reviewed this with an attorney? If yes, proceed. If no, here's a brief to bring to them:
>
> [Generate a 1-page summary: the matter, log entry counts, the ⚠️ flags and close calls, pattern observations (over-designation, vague descriptions), waiver-doctrine posture by privilege type, what could go wrong on service or designation, what to ask the attorney.]
>
> If you need to find a licensed attorney, solicitor, barrister, or other authorised legal professional in your jurisdiction: your professional regulator's referral service is the fastest starting point (state bar in the US, SRA/Bar Standards Board in England & Wales, Law Society in Scotland/NI/Ireland/Canada/Australia, or your jurisdiction's equivalent).

Do not treat the log as service-ready without an explicit yes. First-pass review, sorting, and flagging do not require the gate — service and designation do.
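
The gate, as a minimal sketch. The action names, return labels, and `next_step` are hypothetical, and it assumes the Role has already been read into a boolean. Any action not on the ungated list is treated as gated.

```python
from typing import Optional

# Hypothetical action names for the steps that never need the gate.
UNGATED = {"review", "sort", "flag"}


def next_step(action: str, non_lawyer: bool, answer: Optional[str]) -> str:
    """Return "proceed", "generate_brief", or "ask" for the requested action."""
    if action in UNGATED or not non_lawyer:
        return "proceed"
    reply = (answer or "").strip().lower()
    if reply == "yes":
        return "proceed"  # only an explicit yes opens the gate
    if reply == "no":
        return "generate_brief"  # the 1-page summary for an attorney
    return "ask"  # silence or an ambiguous reply is not a yes
```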

```markdown
[WORK-PRODUCT HEADER — per plugin config ## Outputs — differs by role; see `## Who's using this`]

## Privilege Log Review: [Matter] — [date]

**Applicable rule:** [FRCP 26(b)(5)(A) / state rule / local rule / standing order — pinpoint cites] `[UNCERTAIN — verify currency]`
**Entries reviewed:** [N]
**Results:** [N] ✅ confident priv / [N] ✅+⚠️ priv kept & flagged / [N] ❌ recommend removal (attorney confirms)

### ✅ + ⚠️ Flagged — designation kept, attorney decides

| Entry | Bates | Issue | Evidence for priv | Evidence against | Question |
|---|---|---|---|---|---|
| [N] | [range] | [what's subjective] | [one line] | [one line] | [the specific call to make] |

### ❌ Recommend removing designation (attorney confirms before stripping)

| Entry | Bates | Reason |
|---|---|---|

*Recorded, not executed. The skill does not remove privilege designations from the log — the attorney does, after reviewing the rationale.*

### ✅ Privileged (no action)

[Count. List available on request.]

### Pattern observations

[Repeating issues, over-designation, description problems]

### Marker discipline

- `[VERIFY: factual assertion about document/custodian/date]`
- `[UNCERTAIN: close privilege call / waiver scope / doctrine question]`
- `[CITE NEEDED: rule, local variant, or authority supporting a call]`

---

**Attorney must review all ⚠️ and ❌ before any action.**

**Privileged source material.** This review reads entries and underlying documents that are, by definition, privilege-candidate material. The review output inherits that status — keep it with privileged materials, mark it appropriately, and don't circulate outside the privilege circle. Distributing it can itself waive protection.
```
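
Two mechanical parts of filling in this template are sketched below: reconciling the result counts with the number of entries reviewed, and building table rows that survive free text. The call keys and function names are hypothetical.

```python
from collections import Counter
from typing import Dict, List

CALLS = ("priv", "flag", "not_priv")  # hypothetical keys for the three results


def tally(calls: List[str], entries_reviewed: int) -> Dict[str, int]:
    """Count each result and insist the counts add up to the entries reviewed."""
    counts = Counter(calls)
    result = {c: counts[c] for c in CALLS}
    if sum(result.values()) != entries_reviewed:
        raise ValueError("results do not reconcile with entries reviewed")
    return result


def table_row(cells: List[str]) -> str:
    """Build one Markdown row, escaping pipes and collapsing whitespace and newlines."""
    clean = [" ".join(c.split()).replace("|", "\\|") for c in cells]
    return "| " + " | ".join(clean) + " |"
```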

## What this skill emphatically does not do

- Make close calls. ⚠️ means "a human decides." On any subjective test (dominant purpose, reasonable contemplation, common-interest scope, waiver by later sharing) the skill keeps the privilege designation on and flags.
- Strip a privilege designation from the log based on its own assessment. ❌ is a *recommendation* recorded for the attorney, not an action taken against the log.
- Produce or withhold documents. The skill advises; the attorney decides and acts.
- Guarantee correctness on ✅ calls. The attorney is responsible for the log. This is a first pass.

## Close with the next-steps decision tree

End with the next-steps decision tree per CLAUDE.md `## Outputs`. Customize the options to what this skill just produced — the five default branches (draft the X, escalate, get more facts, watch and wait, something else) are a starting point, not a lock-in. The tree is the output; the lawyer picks.

