---
name: subpoena-triage
description: Triage a subpoena served on the company — classify it, analyze scope/burden/privilege, cross-check the portfolio, and produce an objections framework, compliance plan, and deadline calendar. Use when the user says "we got a subpoena", "served with a subpoena", or shares a subpoena, CID, or third-party document request to evaluate.
argument-hint: "[path-to-subpoena] [--slug=custom-slug]"
---

# /subpoena-triage

1. Read the subpoena from the provided path.
2. Classify (third-party-docs / third-party-depo / party / CID / grand-jury).
3. If grand jury → stop, escalate per `~/.claude/plugins/config/claude-for-legal/litigation-legal/CLAUDE.md`. Otherwise continue.
4. Load `~/.claude/plugins/config/claude-for-legal/litigation-legal/matters/_log.yaml` for cross-check. Load `~/.claude/plugins/config/claude-for-legal/litigation-legal/CLAUDE.md` → landscape, privilege conventions, escalation norms.
5. Follow the workflow and reference below.
6. Extract key fields, analyze scope/burden/privilege, produce objections framework + compliance plan + deadline calendar.
7. Write `~/.claude/plugins/config/claude-for-legal/litigation-legal/inbound/[slug]/triage.md`. Copy or link subpoena to `~/.claude/plugins/config/claude-for-legal/litigation-legal/inbound/[slug]/incoming.[ext]`.
8. Hand off: `/legal-hold --issue` if hold not in place; `/matter-intake` if materiality warrants; `/matter-briefing [slug]` if party subpoena in existing matter.

---

# Subpoena Triage

## Purpose

Subpoenas arrive with deadlines. The failure modes: missing the deadline, over-producing (waiving privilege, absorbing burden we should have objected to), under-producing (contempt exposure), or missing a motion-to-quash window. This skill classifies the subpoena, analyzes it, and produces a compliance plan with an objections framework.

## Jurisdiction assumption

The rule cited in Step 0 is the operative one for this subpoena in this forum. Subpoena practice varies materially: federal (FRCP 45) vs. state equivalents, state-to-state variants, local rules, court-specific standing orders, and the subpoena type (trial, deposition, document production) all change objection deadlines, place-of-compliance limits, privilege-log requirements, and cost-shifting. Every rule output here is a starting-point heuristic — confirm currency and the local variant before asserting in writing.

## Side context

This skill is inherently defensive — a subpoena has been served on the recipient and the posture is respond/object/comply. Read `## Side` in the practice profile. If the user's default side is **plaintiff**, note that receiving a subpoena is common for plaintiffs too (witness subpoenas, third-party requests directed at the plaintiff's own records) but the framing here is always "subpoena served on us, how do we respond." If the user is **defense** (typical), the framing aligns with the default. If the matter has a different posture than the default (e.g., defense practitioner receiving a subpoena in a matter where they're pro se for a family member), prompt the user to confirm posture before proceeding.

## Load context

- The subpoena document (user provides path or drops it in-session)
- `~/.claude/plugins/config/claude-for-legal/litigation-legal/matters/_log.yaml` — for related matter lookup and legal hold status
- `~/.claude/plugins/config/claude-for-legal/litigation-legal/CLAUDE.md` → landscape (regulators we deal with), house privilege conventions, escalation norms

## Workflow

### Step 0: Research the applicable rule

**Before analyzing this subpoena, research the applicable rule of civil procedure for the forum (FRCP 45 for federal, the state equivalent otherwise) and the subpoena type (trial, deposition, document production). Identify: place-of-compliance limits, objection deadlines (these often run from the EARLIER of the compliance date or a fixed number of days after service), privilege-log requirements, and who bears costs. Cite with pinpoint references. Verify currency — rules and local variants change. Flag grand-jury subpoenas for immediate criminal-counsel escalation.**

**No silent supplement.** If a research query to the configured legal research tool (Westlaw, CourtListener, Trellis, Descrybe, or firm platform) returns few or no results for the forum's rule, variant, or pinpoint, report what was found and stop. Do NOT fill the gap from web search or model knowledge without asking. Say: "The search returned [N] results from [tool]. Coverage appears thin for [rule / forum / variant]. Options: (1) broaden the search query, (2) try a different research tool, (3) search the web — results will be tagged `[web search — verify]` and should be checked against a primary source before relying, or (4) stop here. Which would you like?" A lawyer decides whether to accept lower-confidence sources; the skill does not decide for them.

**Source attribution.** Tag every rule reference, case, statute, and regulation in the triage output with where it came from: `[Westlaw]`, `[CourtListener]`, `[Trellis]`, `[Descrybe]`, or the MCP tool name for citations retrieved from a legal research connector; `[web search — verify]` for citations from web search; `[model knowledge — verify]` for citations recalled from training data; `[user provided]` for citations the user supplied (e.g., from the subpoena or prior matter work). Citations tagged `verify` carry higher fabrication risk and should be checked first. Never strip or collapse the tags — they are counsel's fastest signal about which citations to verify before asserting in objections or filings.
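
A minimal sketch of how the tagging rule could be enforced mechanically, so that no citation is rendered without its tag and `verify` items surface first. The tag strings come from the paragraph above; the `Citation` class, the short source keys (`web`, `model`, `user`), and `verification_order` are hypothetical names used only for illustration.

```python
from dataclasses import dataclass
from typing import List

DASH = "\u2014"  # the dash character that appears inside the `verify` tags

# Assumption: the short keys are illustrative; the tag text matches this skill.
FIXED_TAGS = {
    "web": f"[web search {DASH} verify]",
    "model": f"[model knowledge {DASH} verify]",
    "user": "[user provided]",
}


@dataclass(frozen=True)
class Citation:  # hypothetical record type
    text: str
    source: str  # a key of FIXED_TAGS, or a research tool / MCP tool name

    @property
    def tag(self) -> str:
        # Anything that is not a fixed source is treated as a connector name.
        return FIXED_TAGS.get(self.source, f"[{self.source}]")

    def render(self) -> str:
        # Text and tag are always emitted together.
        return f"{self.text} `{self.tag}`"


def verification_order(citations: List[Citation]) -> List[Citation]:
    """Put `verify`-tagged citations first, keeping input order within each group."""
    return sorted(citations, key=lambda c: not c.tag.endswith("verify]"))
```

Deriving the tag from the recorded source, rather than typing it by hand, is one way to keep tags from being dropped or collapsed during drafting.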

### Step 1: Classify

Subpoenas come in flavors with different rules; confirm the specifics against the rule you just researched:

- **Third-party document subpoena (civil)** — we're not a party to the litigation; someone wants our documents. Usual objection categories: relevance, burden, privilege, place-of-compliance / geographic reach.
- **Third-party deposition subpoena** — someone wants an employee to testify. Scope, relevance, burden; possible motion to quash; witness prep required.
- **Party subpoena** — we ARE a party; this is discovery in a litigation we're tracking. Treat as discovery, not inbound — it should map to an existing matter.
- **Regulatory civil investigative demand (CID)** — FTC, SEC, DOJ, state AG. Different rules, different posture; often more deferential but also more consequential.
- **Grand jury subpoena** — criminal. Escalate immediately to criminal counsel; different skill path (outside this skill's scope — flag for escalation).
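
The five categories can be sketched as an ordered decision, which makes the precedence explicit: the highest-stakes category is tested first. The labels match the ones this skill uses in its output; the function name, the four boolean inputs, and the ordering of the middle checks are assumptions, and each input still has to be read off the face of the subpoena by a person or the model.

```python
def classify(
    *,
    grand_jury: bool,
    agency_demand: bool,
    we_are_party: bool,
    seeks_testimony: bool,
) -> str:
    """Return one classification label (hypothetical helper)."""
    # Grand jury is checked first because it halts standard triage.
    if grand_jury:
        return "grand-jury"
    # Assumption: an agency demand outranks the civil categories.
    if agency_demand:
        return "CID"
    # Party status sends the document to an existing matter's discovery workflow.
    if we_are_party:
        return "party"
    # Assumption: a subpoena seeking both testimony and documents is labeled
    # as a deposition subpoena.
    return "third-party-depo" if seeks_testimony else "third-party-docs"
```

A single label can hide a mixed request, so when a deposition subpoena also demands documents, the document-side analysis likely still applies.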

### Step 2: Extract key fields

- **Issuing authority** — court (which), agency (which), counsel (if civil)
- **Issuing party** — who requested (if civil)
- **Case / matter caption** — the litigation we're being asked about
- **Document categories sought** — numbered list
- **Testimony topics** (if depo) — Rule 30(b)(6) designations
- **Deadline for response/objection** — date served + computing the response window per applicable rule
- **Production date** — date by which documents must be produced
- **Geographic scope** — custodians, locations, systems implicated
- **Custodian of record designation** — who at the company is the witness/signatory
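
One way to keep extraction honest is to hold these fields in a record and report what is still blank instead of guessing. This is a sketch: `KeyFields`, its attribute names, and `missing_fields` are hypothetical, and the rules for which fields may be skipped are assumptions read from the "if civil" and "if depo" qualifiers.

```python
from dataclasses import dataclass, field, fields
from datetime import date
from typing import List, Optional


@dataclass
class KeyFields:  # hypothetical record mirroring the Step 2 list
    issuing_authority: Optional[str] = None
    issuing_party: Optional[str] = None
    caption: Optional[str] = None
    categories: List[str] = field(default_factory=list)
    testimony_topics: List[str] = field(default_factory=list)
    date_served: Optional[date] = None
    response_deadline: Optional[date] = None
    production_date: Optional[date] = None
    geographic_scope: List[str] = field(default_factory=list)
    records_custodian: Optional[str] = None


def missing_fields(
    record: KeyFields, *, civil: bool, deposition: bool, seeks_documents: bool
) -> List[str]:
    """List applicable fields that are still empty, in declaration order."""
    skip = set()
    if not civil:
        skip.add("issuing_party")
    if not deposition:
        skip.add("testimony_topics")
    if not seeks_documents:
        # Assumption: a testimony-only subpoena has no categories or production date.
        skip.update({"categories", "production_date"})
    # None and empty lists both count as missing.
    return [
        f.name
        for f in fields(record)
        if f.name not in skip and not getattr(record, f.name)
    ]
```

Anything returned here is a question for the user, not a value to infer.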

### Step 3: Portfolio cross-check

- **Party subpoena → related to existing matter:** verify the caption matches a matter in `_log.yaml`. If yes, route to that matter's workflow; this triage is informational.
- **Third-party subpoena → caption we don't recognize:** capture the parties; log as standalone inbound.
- **Multiple subpoenas from same case:** flag coordinated issuance; a single response strategy may apply.
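
The cross-check can be sketched as a caption match against the matters in `_log.yaml`, passed in as a mapping from matter slug to caption. The function names and route labels are hypothetical. Normalized exact matching is a deliberately simple stand-in; it will miss abbreviated or amended captions.

```python
import re
from typing import Dict, List, Optional


def normalize(caption: str) -> str:
    """Lowercase, drop punctuation, and treat 'vs'/'versus' as 'v'."""
    tokens = re.findall(r"[a-z0-9]+", caption.lower())
    return " ".join("v" if t in ("vs", "versus") else t for t in tokens)


def cross_check(
    classification: str,
    caption: str,
    matters: Dict[str, str],  # matter slug -> case caption, built by the caller
    prior_inbound_captions: List[str],
) -> Dict[str, object]:
    key = normalize(caption)
    related: Optional[str] = next(
        (slug for slug, c in matters.items() if normalize(c) == key), None
    )

    # Route labels are hypothetical.
    if classification == "party":
        route = "existing-matter" if related else "unmatched-party-subpoena"
    else:
        route = "review-related-matter" if related else "standalone-inbound"

    # An earlier inbound subpoena with the same caption suggests coordinated issuance.
    coordinated = any(normalize(c) == key for c in prior_inbound_captions)
    return {"related": related, "route": route, "coordinated": coordinated}
```

A non-match is weak evidence, so comparing docket numbers or party names by eye is still worthwhile before logging anything as standalone.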

### Step 4: Analyze scope, burden, privilege

**Scope / relevance**
- Do the categories map to actual documents we plausibly have?
- Is any category a fishing expedition (overbroad, untethered to claims/defenses of the underlying case)?
- Place of compliance / geographic reach — apply the researched rule; limits differ by subpoena type (trial vs. document vs. deposition).

**Burden**
- Custodians implicated, systems searched, time period
- Estimated volume (rough: small / medium / large / extreme)
- Cost — third-party responders may have cost-shifting available; check the researched rule.
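
A rough way to show the reasoning behind the size band is to multiply custodians by time period by an expected document rate. In this sketch the cutoffs, the per-custodian rate, and `estimate_burden` are all placeholder assumptions rather than benchmarks; the real inputs should come from IT or the review vendor.

```python
from bisect import bisect_right
from typing import Sequence, Tuple

BANDS = ("small", "medium", "large", "extreme")
# Assumption: placeholder document-count cutoffs between the four bands.
PLACEHOLDER_CUTOFFS = (1_000, 25_000, 250_000)


def estimate_burden(
    custodians: int,
    months: int,
    docs_per_custodian_month: int,
    cutoffs: Sequence[int] = PLACEHOLDER_CUTOFFS,
) -> Tuple[int, str]:
    """Return (estimated document count, size band). Hypothetical helper."""
    volume = custodians * months * docs_per_custodian_month
    # A volume equal to a cutoff lands in the higher band.
    return volume, BANDS[bisect_right(cutoffs, volume)]


# Illustrative inputs: 4 custodians, 24 months, 200 documents per custodian-month.
print(estimate_burden(4, 24, 200))  # (19200, 'medium')
```

Recording the three inputs alongside the band gives counsel something concrete to test when deciding whether a burden objection or cost-shifting request is supportable.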

**Privilege**
- Attorney-client or work product likely implicated? (Almost always yes for anything legal-related; often yes for communications involving in-house or outside counsel.)
- Other privileges — trade secret, HIPAA (if applicable), state privilege, common interest
- Privilege log will be required — flag the format per `~/.claude/plugins/config/claude-for-legal/litigation-legal/CLAUDE.md`

**Other objection grounds**
- Confidentiality: is a protective order needed?
- Duplicative: do they already have this from another party?
- Not in our possession, custody, or control: we don't have what they're asking for (record specifically what was searched and why it isn't available)
- Improperly served: check the researched rule's service requirements

### Step 5: Objections framework

Draft a structured objections outline — not the final objections letter, but the outline of what objections apply and why. The user (often with outside counsel) finalizes.

Each objection:
- Legal basis — cite the pinpoint from the rule researched in Step 0
- Specific application to this subpoena (which categories, which custodians)
- Strength (strong / reasonable / weak)
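
The three required elements can be captured in a small record that renders directly into the objections table in the Step 8 template. This is a sketch: `Objection` and `to_row` are hypothetical names, and rejecting incomplete entries is an assumed design choice rather than something the skill mandates.

```python
from dataclasses import dataclass
from typing import Tuple

STRENGTHS = ("strong", "reasonable", "weak")


@dataclass(frozen=True)
class Objection:  # hypothetical record type
    ground: str
    legal_basis: str  # pinpoint cite from the Step 0 research, with its source tag
    applies_to: Tuple[str, ...]  # categories and/or custodians
    strength: str

    def __post_init__(self) -> None:
        # Assumption: an objection missing a basis or an application is not usable.
        if not self.legal_basis or not self.applies_to:
            raise ValueError("objection needs a legal basis and a specific application")
        if self.strength not in STRENGTHS:
            raise ValueError(f"strength must be one of {STRENGTHS}")

    def to_row(self) -> str:
        """Render one markdown table row; the SME box always starts unchecked."""
        cells = (self.ground, self.legal_basis, ", ".join(self.applies_to), self.strength)
        # Escape pipes so cell text cannot split the row into extra columns.
        escaped = [c.replace("|", "\\|") for c in cells]
        return "| " + " | ".join(escaped) + " | [ ] |"
```

Leaving no way to pre-check the last column keeps SME verification a human step.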

### Step 6: Compliance plan

Even when objecting, we often produce some of what's requested. Plan:

- **Scope of likely production** — after objections, what we'd produce
- **Custodians to search** — names and systems
- **Date range**
- **Review protocol** — who reviews for privilege (us, outside counsel, contract reviewers)
- **Production format** — per the subpoena or per negotiated protocol (TIFF+load file, native, PDF)
- **Privilege log requirements** — format, fields

### Step 7: Deadlines

Use the deadlines identified in the Step 0 research. Objection deadlines often fall on the EARLIER of the compliance date or a fixed number of days after service; do not default to a single number without checking the applicable rule and local variant.

- **Response deadline:** per the researched rule; note whether the user needs more time (seeking an extension through meet-and-confer is standard)
- **Objection deadline:** per the researched rule (federal / state rule + any local variant)
- **Production date:** applies if no objections succeed
- **Motion-to-quash window:** if pursuing that path, confirm what counts as timely in this forum; a late motion may be denied on timing alone

Calendar all of these immediately.
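
A minimal sketch of the earlier-of computation, showing why a short compliance date can pull the objection cutoff forward. The function names are hypothetical, the window length is a required input from the Step 0 research (the 14 in the example is a placeholder), and the "calendar by" date is an assumed conservative internal target, not the forum's official time-computation method.

```python
from datetime import date, timedelta
from typing import FrozenSet


def objection_cutoff(served: date, window_days: int, compliance: date) -> date:
    """Earlier of the compliance date or `window_days` after service.

    `window_days` has no default on purpose: it must come from the researched rule.
    Assumption: plain calendar-day counting that excludes the day of service.
    """
    return min(compliance, served + timedelta(days=window_days))


def calendar_by(cutoff: date, holidays: FrozenSet[date] = frozenset()) -> date:
    """Last business day strictly before the cutoff (conservative internal target)."""
    day = cutoff - timedelta(days=1)
    # weekday() is 5 for Saturday and 6 for Sunday.
    while day.weekday() >= 5 or day in holidays:
        day -= timedelta(days=1)
    return day


served = date(2025, 3, 3)  # illustrative dates; 14 is a placeholder window
far = objection_cutoff(served, 14, compliance=date(2025, 3, 28))
near = objection_cutoff(served, 14, compliance=date(2025, 3, 12))
print(far, calendar_by(far))    # 2025-03-17 2025-03-14
print(near, calendar_by(near))  # 2025-03-12 2025-03-11
```

Rolling backward rather than forward trades a day or two of working time for not depending on a weekend or holiday extension that the forum may compute differently. The legal deadline itself still needs `[SME VERIFY]`.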

### Step 8: Write triage

Output: `~/.claude/plugins/config/claude-for-legal/litigation-legal/inbound/[slug]/triage.md`.

```markdown
[WORK-PRODUCT HEADER — per plugin config ## Outputs — differs by role; see `## Who's using this`]

# Subpoena Triage

> **NOT A SUBSTITUTE FOR OUTSIDE COUNSEL.** This is a structured classification and scoping read to support fast decisions on deadlines, holds, and engagement. Every rule reference is a starting-point heuristic; jurisdiction-specific analysis, objections finalization, motions practice, and merit calls on privilege require licensed counsel familiar with the forum. Engage outside counsel for any subpoena above routine third-party document scope.

**Slug:** [slug]
**Served:** [YYYY-MM-DD]
**Served on:** [entity / registered agent]
**Incoming file:** [path]
**Classification:** [third-party-docs / third-party-depo / party / CID / grand-jury]

---

## Key fields

- **Issuing authority:** [court/agency]
- **Issuing party:** [name]
- **Case caption:** [caption]
- **Response deadline:** [date]
- **Production date:** [date]
- **Motion-to-quash window:** [date range]

## Categories sought (summary)

[numbered list, concise]

## Custodians / systems likely implicated

[list]

---

## Portfolio cross-check

**Related matter:** [slug or "none"]
**If party subpoena:** [routed to existing matter or new matter?]
**If third-party:** [standalone inbound]

---

## Scope & burden analysis

**Scope:** [relevance assessment by category]
**Burden estimate:** [small / medium / large / extreme — with reasoning]
**Geographic reach issues:** [any]

## Privilege analysis

*Privilege scoping is a first-pass read; final call is counsel's, not this skill's.*

**Attorney-client / work product likely implicated:** [yes/no + which categories] `[SME VERIFY]`
**Other privileges:** [trade secret, HIPAA, state, common interest] `[SME VERIFY]`
**Privilege log format required:** [per `~/.claude/plugins/config/claude-for-legal/litigation-legal/CLAUDE.md`]

---

## Objections framework

*Every row below requires `[SME VERIFY]` before asserting in writing — jurisdiction, rule currency, waiver risk.*

| Objection | Legal basis | Applies to | Strength | SME verified? |
|---|---|---|---|---|
| Relevance | [rule] | [categories] | [strong/reasonable/weak] | [ ] |
| Burden | [rule] | [categories] | | [ ] |
| Privilege | A/C, WP | [all producing docs] | strong (always) | [ ] |
| Duplicative | [rule/doctrine] | [if applicable] | | [ ] |
| [other] | | | | [ ] |

---

## Compliance plan (if responding)

- **Scope of likely production:** [after objections]
- **Custodians / systems:** [list]
- **Date range:** [range]
- **Review protocol:** [who, how]
- **Production format:** [format]
- **Privilege log:** [format, est. entries]

---

## Deadlines (calendar these)

*All deadlines below come from the Step 0 rule research. `[SME VERIFY]` confirms the rule, variant, and computation for this forum and this subpoena type — state variants and local rules differ.*

- **Response deadline:** [date] `[SME VERIFY]`
- **Objection deadline:** [date] — cite: [rule + pinpoint] `[SME VERIFY]`
- **Meet-and-confer by:** [date] (typically before objection deadline) `[SME VERIFY]`
- **Production date:** [date]

---

## Immediate actions

- [ ] Legal hold issued — [yes/no] — if no, run `/legal-hold [slug] --issue` with subpoena scope
- [ ] Outside counsel engaged — [yes/who/TBD]
- [ ] Meet-and-confer scheduled — [date]
- [ ] Matter created in log — [yes/no/TBD — usually yes for anything above the smallest third-party docs subpoena]
- [ ] Insurance / cost-shifting analysis — [if burden is large]
- [ ] Internal escalation — [who]

---

## Recommendation

[Two paragraphs: what to do. Objection posture. Production posture. Whether outside counsel handles objections or we do. Whether to move to quash.]

---

## Citation verification

Every rule reference, case, statute, and regulation in this triage — including the Step 0 research citations, objection bases, and the privilege-log format pointer — is AI-generated and unverified. Before relying on any cite (especially in objections, a motion to quash, or correspondence with the issuing party), run a verification pass against a legal research tool (Westlaw, CourtListener, Trellis, Descrybe, or your firm's platform) for accuracy, good law status, and local variants. Fabricated or misquoted citations in filed documents have resulted in sanctions. Source tags on each citation (e.g., `[Westlaw]`, `[web search — verify]`) show where it came from; `verify` tags carry higher fabrication risk and should be checked first.
```
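
The output locations can be derived from the slug and the incoming file's extension. The base directory and file names come from this skill; the default slug when `--slug` is omitted follows the inbound folder's slug convention, `[type]-[sender-short]-[yyyy-mm]` (for example `subpoena-smith-v-us-2026-04`), and both function names are hypothetical.

```python
import re
from pathlib import Path
from typing import Optional, Tuple

BASE = Path("~/.claude/plugins/config/claude-for-legal/litigation-legal")


def make_slug(sender_short: str, year_month: str, override: Optional[str] = None) -> str:
    """Use --slug if given; otherwise build [type]-[sender-short]-[yyyy-mm]."""
    raw = override if override else f"subpoena-{sender_short}-{year_month}"
    # Collapsing everything but letters and digits also removes path separators.
    slug = re.sub(r"[^a-z0-9]+", "-", raw.lower()).strip("-")
    if not slug:
        raise ValueError("cannot derive a slug; ask the user for one")
    return slug


def inbound_paths(slug: str, source: Path, base: Path = BASE) -> Tuple[Path, Path]:
    """Return (triage.md path, incoming.[ext] path) without creating anything."""
    folder = base.expanduser() / "inbound" / slug
    # Path.suffix includes the leading dot, e.g. ".pdf".
    return folder / "triage.md", folder / f"incoming{source.suffix}"
```

Two subpoenas from the same sender in the same month would get the same default slug under this scheme, so checking for an existing folder before writing avoids overwriting an earlier triage.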

### Step 9: Hand off

**Before responding to the subpoena (serving objections, producing documents, appearing for deposition, or filing a motion to quash — any substantive response to the issuing party or court):** Read `## Who's using this` in `~/.claude/plugins/config/claude-for-legal/litigation-legal/CLAUDE.md`. If the Role is Non-lawyer:

> Responding to a subpoena has legal consequences — missing a deadline risks contempt, over-producing waives privilege, under-producing risks sanctions. Have you reviewed this with an attorney? If yes, proceed. If no, here's a brief to bring to them:
>
> [Generate a 1-page summary: the subpoena type, issuing authority, deadlines, scope of what's sought, objections framework and strength, privilege and burden issues, proposed response posture, what could go wrong, what to ask the attorney.]
>
> If you need to find a licensed attorney, solicitor, barrister, or other authorised legal professional in your jurisdiction: your professional regulator's referral service is the fastest starting point (state bar in the US, SRA/Bar Standards Board in England & Wales, Law Society in Scotland/NI/Ireland/Canada/Australia, or your jurisdiction's equivalent).

Do not proceed past this gate without an explicit yes. Triage, scoping, and internal calendaring do not require the gate — the response to the issuing authority does.

- If classified as **grand jury subpoena** → stop, flag for escalation per `~/.claude/plugins/config/claude-for-legal/litigation-legal/CLAUDE.md`, do not proceed with standard triage.
- If classified as **CID**: flag that regulator-specific norms apply; recommend outside regulatory counsel.
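- Otherwise: offer to create a matter (usually yes, since subpoenas are almost always material enough to track). For a party subpoena that already maps to a matter, hand off to `/matter-briefing [slug]` instead.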
- If a legal hold isn't issued with subpoena scope, hand off to `/legal-hold --issue` immediately.
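
The gate and the hand-off branches can be sketched as two small functions, which keeps "may we respond externally" separate from "what happens next internally." The function names and the plain-text action strings are hypothetical; the slash commands and the `Non-lawyer` role value come from this skill, and treating only a literal "yes" as consent is an assumed reading of "explicit yes."

```python
from typing import List, Optional


def may_respond(role: str, attorney_review_answer: Optional[str]) -> bool:
    """Gate for any substantive response to the issuing party or court."""
    if role != "Non-lawyer":
        return True
    # Assumption: silence or anything other than "yes" keeps the gate closed.
    return (attorney_review_answer or "").strip().lower() == "yes"


def hand_offs(
    classification: str, related_slug: Optional[str], hold_covers_scope: bool
) -> List[str]:
    """Internal next steps; these do not require the gate."""
    if classification == "grand-jury":
        # Standard triage stops here.
        return ["escalate to criminal counsel"]

    steps = []
    if not hold_covers_scope:
        # Listed first because the hold hand-off is immediate.
        steps.append("/legal-hold --issue")
    if classification == "CID":
        steps.append("recommend outside regulatory counsel")
    elif classification == "party" and related_slug:
        steps.append(f"/matter-briefing {related_slug}")
    else:
        steps.append("offer /matter-intake")
    return steps
```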

## Close with the next-steps decision tree

End with the next-steps decision tree per CLAUDE.md `## Outputs`. Customize the options to what this skill just produced — the five default branches (draft the X, escalate, get more facts, watch and wait, something else) are a starting point, not a lock-in. The tree is the output; the lawyer picks.

## What this skill does not do

- **Draft the final objections letter.** Produces the framework; the user and outside counsel draft the letter (future: a dedicated objections-draft skill).
- **Move to quash.** Surfaces the option; the motion is legal work that requires jurisdiction-specific analysis.
- **Validate rules across jurisdictions.** The Step 0 research produces the operative rule for this subpoena; the skill doesn't independently confirm currency or local variants. Flag for counsel verification before acting.
- **Handle grand jury subpoenas.** Escalates. This is outside the triage scope.
